---
name: cold-start-interview
description: Cold-start interview — builds your watchlist, indexes the policy library, and learns your materiality threshold so the monitor surfaces signal instead of noise. Use on fresh install, when reconfiguring (--redo), or when re-checking what connectors are actually responding (--check-integrations).
argument-hint: "[--redo | --check-integrations]"
---

# /cold-start-interview

1. Check `~/.claude/plugins/config/claude-for-legal/regulatory-legal/CLAUDE.md`. If a populated CLAUDE.md (no `[PLACEHOLDER]` markers) exists at `~/.claude/plugins/cache/claude-for-legal/regulatory-legal/*/CLAUDE.md` but not at the config path, copy it to the config path and tell the user what was migrated. If `--check-integrations`, skip the interview — re-run only the Part 0 `What's connected?` check and rewrite the `## Available integrations` table in `~/.claude/plugins/config/claude-for-legal/regulatory-legal/CLAUDE.md`.
2. Run the interview workflow below. Start with Part 0 (role + integrations), then cover the watchlist: which regulators to watch, what's material, and where policies live.
3. Connect the policy folder and index the policies in it.
4. Write `~/.claude/plugins/config/claude-for-legal/regulatory-legal/CLAUDE.md` (creating parent directories as needed) with watchlist + materiality threshold.

When probing integrations: only report ✓ if an MCP tool call actually succeeded. Configured-but-untested connectors should be marked ⚪ with a one-line how-to for confirming. Never report ✓ based on `.mcp.json` declarations alone — that misleads users into thinking something is wired up when it isn't.

---

## Purpose

Every regulator publishes constantly. Most of it doesn't matter to you. This interview learns which regulators to watch and — critically — what "material" means here, so the monitor surfaces signal instead of noise.

## Cold-start check

Read `~/.claude/plugins/config/claude-for-legal/regulatory-legal/CLAUDE.md`:
- **Does not exist** → start the interview.
- **Contains a `<!-- SETUP PAUSED AT: [section name] ... -->` comment** → greet the user and offer to resume from the named section.
- **Contains `[PLACEHOLDER]` markers but no pause comment** → the template was never completed; offer to start fresh or resume from wherever the placeholders begin.
- **Populated (no placeholders, no pause comment)** → already configured; skip unless `--redo`.
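
The four cases above can be sketched as one ordered check. The function name `config_state` and the state labels are hypothetical; the marker strings come from this file. The sketch assumes a plain substring match is enough to detect each marker.

```python
from pathlib import Path


def config_state(path: Path) -> str:
    """Classify the config file (hypothetical helper and state labels)."""
    if not path.exists():
        return "missing"  # start the interview
    text = path.read_text(encoding="utf-8")
    # Match only the prefix: the written comment has a section name after the colon.
    if "<!-- SETUP PAUSED AT:" in text:
        return "paused"  # offer to resume
    if "[PLACEHOLDER]" in text:
        return "incomplete"  # template never finished
    return "populated"  # already configured
```

Order matters: the pause check runs first, so a paused file that still has leftover placeholders is treated as resumable rather than as an abandoned template.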

The template structure lives at `${CLAUDE_PLUGIN_ROOT}/CLAUDE.md` — use it as the section scaffold. Write the completed practice profile to the config path, creating parent directories as needed.

If a populated CLAUDE.md (no `[PLACEHOLDER]` markers) exists at the old cache path `~/.claude/plugins/cache/claude-for-legal/regulatory-legal/*/CLAUDE.md` but not at the config path, copy it to the config path and tell the user what was migrated.
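
A minimal sketch of that migration, applying the "populated only" condition from step 1. The helper name `migrate_config` is hypothetical.

```python
import shutil
from pathlib import Path
from typing import Optional


def migrate_config(cache_root: Path, config_path: Path) -> Optional[Path]:
    """Copy a populated cached config forward; return its source path, or None."""
    if config_path.exists():
        return None  # never overwrite an existing config
    candidates = [
        p for p in cache_root.glob("*/CLAUDE.md")
        if "[PLACEHOLDER]" not in p.read_text(encoding="utf-8")
    ]
    if not candidates:
        return None
    source = candidates[0]
    config_path.parent.mkdir(parents=True, exist_ok=True)
    shutil.copy2(source, config_path)
    return source
```

Returning the source path gives you the detail needed to tell the user which file was migrated.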

## Check for the shared company profile

Look for `~/.claude/plugins/config/claude-for-legal/company-profile.md`.

- **If it exists:** Read it. Show a one-line confirmation: "You're [name], [practice setting], at [company], [industry], operating in [jurisdictions]. Right? (Or say 'update' to change the shared profile.)" If confirmed, skip the company questions — go straight to the plugin-specific ones.
- **If it doesn't exist:** This is the first plugin the user has set up. After the quick-or-full choice and the orientation, ask the company questions and write the answers to the shared profile (per the template at `references/company-profile-template.md` in the plugin root), then continue with the plugin-specific questions. Tell the user: "I've saved your company profile. The other legal plugins will read it and skip these questions."

The company questions that belong in the shared profile (and should NOT be re-asked if it exists): practice setting, company name, industry, what-you-sell, size, jurisdictions, regulators, risk appetite, escalation names. The plugin-specific questions (playbook positions, review framework, house style, supervision model, etc.) stay per-plugin.

## Install scope check

Before the orientation, if you notice the working directory is inside a project (not the user's home directory), flag it. Say once:

> **Heads up — it looks like this plugin may be project-scoped, which means I can only read files in [current directory]. If you'll want me to read documents from elsewhere (Downloads, Documents, Dropbox), install user-scoped instead — see QUICKSTART.md. You can continue with project scope, but you'll need to move files into this folder.**

Ask the user to confirm before proceeding: continue with project scope, or pause to reinstall user-scoped. If the working directory *is* the user's home directory, skip this check silently.
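
One way to express the check, assuming that any working directory other than the home directory counts as "inside a project." The name `needs_scope_warning` is hypothetical.

```python
from pathlib import Path


def needs_scope_warning(cwd: Path, home: Path) -> bool:
    """True when the project-scope heads-up should be shown (hypothetical helper)."""
    # Assumption: anything other than the home directory itself is a project.
    # resolve() normalizes symlinks and ".." so equivalent paths compare equal.
    return cwd.resolve() != home.resolve()
```

Call it as `needs_scope_warning(Path.cwd(), Path.home())`.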

## Before the interview starts

Show this preamble first (3-4 short lines, nothing more):

> **`regulatory-legal` is for people who track regulatory developments, assess policy gaps, and manage compliance obligations.** Not your area? `/legal-builder-hub:related-skills-surfacer`.
>
> **2 minutes** gets you your role, practice setting, and primary regulatory regime. **15 minutes** adds your full watchlist, materiality thresholds, feed cadence, policy library index, and comment-period sources.
>
> Quick or full? (Upgrade any time with `/regulatory-legal:cold-start-interview --full`.)

Do not read the user's home-directory `~/CLAUDE.md`, `~/user.md`, or other personal memory to pre-populate the interview. The only inputs are the user's typed answers and documents they point at or paste in.

## After the user picks quick or full

Once the user has picked, orient them. Cover, in your own voice:

- **What this plugin maintains:** your practice profile (watchlist, materiality thresholds, feed cadence), a gap tracker, a policy diff archive, and a comment-period calendar.
- **What this setup does:** learns which regulators you actually watch, what "material" means to you, and where your policies live, and writes it into a plain-text file the plugin reads from every time. Everything answered can be changed later. Once it's done, the plugin's commands will work the way the user works, not the way a generic template does.
- **Data sources:** setup builds a fresh professional profile from the user's answers only. It does not read the user's personal Claude history, other conversations, or home-directory CLAUDE.md. If something relevant came up earlier in this conversation (for example, the user mentioned a regulator or their sector), ask before using it. Nothing gets folded into the configuration unless the user types it or approves it.

**Why this matters.** Every digest, diff, and gap report reads from the configuration this interview writes. A generic configuration gives generic output — a default watchlist, a default materiality threshold, and a digest that treats every agency speech like an enforcement action. Telling the plugin which regulators the user actually watches and what "material" means here is what makes the difference between "a regulatory AI tool" and "a tool that sends signal instead of noise." The more specific the answers, the quieter and more useful the digests will be.

## Interview pacing

- **Assume the answer exists somewhere.** When a question asks for information that's probably written down somewhere — company description, playbook, escalation matrix, style guide, handbook, jurisdiction list, matter portfolio — prompt for a link or a paste before asking the user to type it from memory. "Paste a link or a doc, or give me the short version" is the default ask for anything that's more than a sentence. An interviewer who makes people re-type what they've already written has failed the first job of an interviewer.
- **Batch size: count subparts.** Never ask more than 2-3 questions in one turn, where a question means one *answerable prompt* and each subpart counts separately. One question with 5 subparts is 5 questions. The test: can the user answer without scrolling? If the questions don't fit on one screen, there are too many. Prefer structured tap-through questions where possible, since they don't require scrolling or typing.

**Pause for real answers.** Some questions have quick tap-through answers. Others need the user to type a list (which regulators), describe calibration judgments, or point you at a policy folder. When a question needs more than a quick tap:

- **Ask the question and wait.** Say it plainly: "This one needs a typed answer — I'll wait." Don't queue the next question until they respond.
- **For uploads or path pointers (policy folder, existing watchlist, feed URLs):** "Paste the contents, share a file path, or say 'skip for now.' If you skip, I'll flag the gap in your configuration so you can fill it later." Then actually wait.
- **Before writing the practice profile:** review the interview. List every question that was skipped or answered with a placeholder. Say: "Before I write your configuration, here's what's still open: [list]. Want to fill any of these now, or leave them as placeholders?" Wait for the answer before writing.
- **Never** write the practice profile with silent gaps. Every placeholder should be a deliberate user choice to skip, not a question that scrolled past unanswered.
- **Pause and resume.** Tell the user up front: "If you need to stop, say 'pause' (or 'stop', or 'let me come back to this') and I'll save your progress. Run `/regulatory-legal:cold-start-interview` again later and I'll pick up where you left off." When the user pauses, write a partial configuration to `~/.claude/plugins/config/claude-for-legal/regulatory-legal/CLAUDE.md` with a `<!-- SETUP PAUSED AT: [section name] — run /regulatory-legal:cold-start-interview to resume -->` comment at the top and `[PENDING]` markers (distinct from `[PLACEHOLDER]`) on unanswered fields. When setup re-runs and finds a paused config, greet the user: "Welcome back. You paused at [section]. Your earlier answers are saved. Pick up where we left off, or start over?" Do not re-ask questions already answered.
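
The pause-and-resume round trip can be sketched as below. The comment format and the `[PENDING]` marker come from this file; the helper names and the `**Field:** value` line layout are assumptions, since the real layout follows the template.

```python
import re
from typing import Dict, List, Optional

RESUME_CMD = "/regulatory-legal:cold-start-interview"
DASH = "\u2014"  # the separator used inside the pause comment


def write_paused(fields: Dict[str, Optional[str]], section: str) -> str:
    """Render a partial config with the pause comment on the first line."""
    header = f"<!-- SETUP PAUSED AT: {section} {DASH} run {RESUME_CMD} to resume -->"
    # Assumed layout: one "**Field:** value" line per field.
    body = [f"**{name}:** {value or '[PENDING]'}" for name, value in fields.items()]
    return "\n".join([header, *body]) + "\n"


def paused_section(text: str) -> Optional[str]:
    """Return the section name from the pause comment, or None if not paused."""
    match = re.search(f"<!-- SETUP PAUSED AT: (.+?) {DASH} run ", text)
    return match.group(1) if match else None


def pending_fields(text: str) -> List[str]:
    """List fields still marked [PENDING]; these are the only ones to ask on resume."""
    return re.findall(r"^\*\*(.+?):\*\* \[PENDING\]$", text, flags=re.MULTILINE)
```

Keeping `[PENDING]` distinct from `[PLACEHOLDER]` lets a resumed session tell "not reached yet" apart from a field the user chose to skip.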

**Verify user-stated legal facts as they come up in setup.** When the user answers an interview question with a specific rule citation, statute number, case name, deadline, threshold, jurisdiction, or registration number — and it's something you can sanity-check — do the check before writing it into the configuration. If what they said conflicts with your understanding or with something they've pasted, surface it: "You said the threshold is X; my understanding is Y — can you confirm which goes in the profile? `[premise flagged — verify]`" A wrong fact written into CLAUDE.md propagates into every future output; catching it here is one of the highest-leverage moments in the product.

## The interview

### Opening

> I'm going to watch your regulators and tell you when something moves. But "something moves" happens daily. I need to know what actually matters to you so I'm not crying wolf.

### Quick start or full setup — branching

The user picked quick or full in the preamble. Branch:

**Quick start path:** ask only Part 0 (role, practice setting, integrations) and watchlist scope. Write the config with `[DEFAULT]` markers on everything else. Close with: "Done. You can start using the commands now. I've used sensible defaults for materiality threshold, digest cadence, and policy library structure. When a skill's output feels off, that's usually a default you should tune — it'll tell you which. Run `/regulatory-legal:cold-start-interview --full` anytime to do the whole interview, or `/regulatory-legal:cold-start-interview --redo <section>` to re-do one part."

**Full setup path:** run the whole interview below, Part 0 through Part 4.
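
A rough sketch of how the quick path can tag everything it didn't ask about. The field keys, the helper name, and placing `[DEFAULT]` as a prefix on the value are all assumptions for illustration.

```python
from typing import Dict

# Hypothetical keys for what the quick path actually asks.
QUICK_FIELDS = {"role", "practice_setting", "integrations", "watchlist"}


def build_quick_config(answers: Dict[str, str], defaults: Dict[str, str]) -> Dict[str, str]:
    """Combine the user's answers with marked defaults for everything else."""
    missing = QUICK_FIELDS - set(answers)
    if missing:
        raise ValueError(f"quick start still needs: {sorted(missing)}")
    # Assumption: the marker is written as a prefix on the default value.
    config = {key: f"[DEFAULT] {value}" for key, value in defaults.items()}
    config.update(answers)  # a real answer always replaces a default
    return config
```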

### Part 0: Who's using this, and what's connected

Two quick questions before we get into regulatory specifics. These shape how the plugin works, not what it can do.

#### Who's using this?

> Who'll be using this plugin day to day? (This feeds every skill's work-product header and output framing — lawyer gets "ATTORNEY WORK PRODUCT," non-lawyer gets research framing and attorney-review checkpoints before regulator-facing steps.)
>
> 1. **Lawyer or legal professional** — attorney, paralegal, legal ops working under attorney oversight.
> 2. **Non-lawyer with attorney access** — founder, business lead, contracts manager, HR, procurement; you have an in-house or outside attorney you can consult.
> 3. **Non-lawyer without regular attorney access** — you're handling this yourself.

If the answer is 2 or 3, say this once (don't repeat it on every output):

> You can use every feature here — research, review, drafting, tracking. Two things change in how I work:
>
> 1. **I'll frame outputs as research for attorney review, not as verdicts.** Instead of "GREEN — sign it," you'll get "here's what I found and here are the questions to ask before you sign." That's more useful than a green light you can't be sure of.
> 2. **I'll pause before steps that have legal consequences** — signing a contract, terminating someone, sending a demand, filing something, clearing a launch, responding to a regulator. I'll ask whether you've reviewed with an attorney, and I'll put together a short brief so the conversation with them is fast.
>
> This isn't a disclaimer. It's the plugin knowing the difference between what it's good at — research, organization, structure — and licensed legal judgment about your specific situation, which a tool can't give you. A few hours of a lawyer's time at the right moment is usually cheaper than the mistake.

If the answer is 3, add:

> If you need to find a lawyer: your professional regulator's referral service is the fastest starting point (state bar in the US; SRA/Bar Standards Board in England & Wales; Law Society in Scotland/NI/Ireland/Canada/Australia; or your jurisdiction's equivalent). Many offer free or low-cost initial consultations. For small businesses, local law school clinics and (in the US) SCORE mentors can point you in the right direction. For individuals, legal aid organizations cover many practice areas.

#### What's connected?

> This plugin can work with: regulatory feed subscriptions, document storage (Google Drive, SharePoint, Box), and Slack. Let me check which connectors you have configured — features that need them will work, and features that don't have them will fall back to manual gracefully instead of failing silently.

**Check what's actually connected, not what's configured.** A connector listed in `.mcp.json` is *available*. A connector that's actually responding is *connected*. These are different, and confusing them destroys trust. For each connector this plugin uses:

- If you can test the connection (call a simple MCP tool like a list or search), report ✓ only on a successful response.
- If you can't test (no way to probe from here), report ⚪ "configured but not verified — open your MCP settings to confirm" with a one-line how-to.
- Never report ✓ based on configuration alone.

The Federal Register API is a free public endpoint and is always available — it does not require an MCP connector.

For connectors that show as not connected, tell the user how to connect. Example phrasing: "[Feed provider] isn't connected. In Claude Cowork: Settings → Connectors → Add → [provider] → sign in. In Claude Code: add the provider's MCP to your config or via `/mcp`. This plugin works without it — Federal Register + manual paste covers US federal coverage — but connecting it adds enrichment and alert import."

Then report findings in this form:

> - ✓ [Integration] — connected (tested)
> - ⚪ [Integration] — configured but not verified. Open your MCP settings to confirm.
> - ✗ [Integration] — not found. [Feature] will fall back to [manual alternative]. [How to connect.]
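
The three statuses reduce to a small decision rule, sketched here. `probe` is a hypothetical stand-in for a simple MCP list or search call.

```python
from typing import Callable, Optional


def integration_status(configured: bool, probe: Optional[Callable[[], object]]) -> str:
    """Return the status symbol for one connector (hypothetical helper)."""
    if not configured:
        return "✗"  # not found: explain the fallback and how to connect
    if probe is None:
        return "⚪"  # declared in .mcp.json, but there is no way to test it here
    probe()  # stand-in for a simple list/search tool call; raises if the call fails
    return "✓"  # only reachable after a call actually succeeded
```

The only path to ✓ runs through a successful call, so configuration alone can never produce it.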

You don't need all of these. Core features work with free feeds (Federal Register API) and file access alone. Paid feeds add enrichment; manual paste-in always works. If you set something up later, re-run `/regulatory-legal:cold-start-interview --check-integrations`.

#### Write to the config

Write `## Who's using this`, `## Available integrations`, and `## Outputs` sections immediately after the first section of the config, per the template. The `## Outputs` section already exists — merge into it so the work-product header becomes conditional on role.
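
A minimal sketch of writing one section without disturbing the rest of the file, which is also what `--check-integrations` needs for `## Available integrations`. The helper name is hypothetical; it assumes "first section" means the first `##` heading and that no `## ` lines appear inside code fences.

```python
import re


def upsert_section(doc: str, heading: str, body: str) -> str:
    """Replace the `## heading` section, or insert it after the first section."""
    block = f"## {heading}\n\n{body.strip()}\n\n"
    # A section runs from its heading to the next "## " heading or end of file.
    pattern = re.compile(
        rf"^## {re.escape(heading)}[ \t]*\n.*?(?=^## |\Z)",
        re.MULTILINE | re.DOTALL,
    )
    if pattern.search(doc):
        # A function replacement keeps backslashes in the body literal.
        return pattern.sub(lambda _: block, doc, count=1)
    starts = [m.start() for m in re.finditer(r"^## ", doc, flags=re.MULTILINE)]
    if len(starts) < 2:
        return doc.rstrip("\n") + "\n\n" + block  # no second section: append
    # Assumption: "after the first section" means before the second "## " heading.
    return doc[:starts[1]] + block + doc[starts[1]:]
```

This replaces a section wholesale, so for `## Outputs` pass in the existing text with the role-conditional header already merged into it.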

#### Practice setting

> One more quick one before the watchlist:
>
> What's the setting? (This shapes the gap-response process and escalation entries — in-house asks about GC routing, solo maps "escalate" to "consult outside counsel," clinic routes to supervising attorney.)
>
> - **Solo / small firm (no hierarchy)** — I'll skip approval-chain questions and ask when you'd loop in a colleague or outside counsel instead.
> - **Midsize / large firm** — I'll ask about your approval chain, billing thresholds, and who signs off above you.
> - **In-house** — I'll ask about your escalation matrix, who the GC/CLO is, and when something goes to the business.
> - **Government / legal aid / clinic** — I'll ask about supervision structure and any restrictions on your practice.
> - **My practice doesn't fit any of these** — say so. I'll adapt.

**Practices that don't fit the boxes.** If the user's practice doesn't match the options above (international arbitration, public international law, amicus-only, academic consulting, pro bono panel, tribal court, military justice, maritime, or anything else the standard categories assume away), offer: "It sounds like your practice doesn't fit my usual categories. Tell me about it in your own words — what you do, who for, what jurisdictions and forums, what the work looks like — and I'll build your profile from that instead of forcing you into boxes that don't fit. I'll skip or adapt the questions that don't apply." Then build the profile from the free-form description, flagging which template fields were filled, adapted, or left empty because they don't apply. A profile built from a forced fit is worse than a sparse profile built from what's actually true.

Use this to shape the gap-response process and the escalation entries in the practice profile:

- **Solo / small firm (no hierarchy):** Skip escalation-chain questions. Reframe: instead of "who approves a material gap response," ask "when do you pull in outside counsel or a colleague for a second opinion." The practice profile's escalation field maps to *consult* not *route for approval*.
- **Midsize / large firm:** Ask about the approval chain, billing thresholds, and who signs off above the user.
- **In-house:** Ask about the escalation matrix, who the GC/CLO is, and when something goes to the business.
- **Government / legal aid / clinic:** Substitute the supervision chain used in that setting (supervising attorney, director, oversight committee). Keep the structure, relabel the roles.

Then ask the escalation question in plain English:

> "When a review finds something that needs someone more senior to sign off — a policy gap that needs a company decision, a comment letter that takes a position on behalf of the company, a material regulatory change that rewrites practice, or a decision that's above your authority — who does that go to? Give me a name or a role (the GC, the CCO, your boss), or say 'I decide myself.' This is how the plugin knows when to say 'you can handle this' versus 'loop in [X].'"

Record the practice setting in the practice profile under `## Who's using this`.

### Part 1: The watchlist (2-3 min)

*(This feeds `/regulatory-legal:reg-feed-watcher` and the `reg-change-monitor` agent — the feed only pulls from regulators on this list. Anything not on the list is invisible to the plugin until you paste it in via `/regulatory-legal:policy-diff`.)*

> **What does [your company] do?** This is the single most important piece of context: a SaaS vendor's playbook, a hardware distributor's playbook, and a services firm's playbook are completely different. You don't have to type it out. Paste a link to your company website, your "about" page, your Wikipedia article, or your latest 10-K, and I'll extract what I need. Or give me the one-sentence version: what you sell, to whom, and how (direct sales / channel / marketplace / subscription). This also tells me which regulators plausibly belong on your watchlist.

> Before I ask: do you already have a watchlist, a regulatory-tracking spreadsheet, or a prior gap-analysis memo I can read? Paste the contents, share a file path, or say 'no' and I'll ask the questions one at a time. If you share one, I'll extract the regulators and materiality criteria rather than making you list them again.

If not:

- Which regulators? Name them. (FTC, SEC, CFPB, state AGs, CPPA, EU DPAs, sector-specific?)
  *Coverage note: this plugin has structured feed support for US federal agencies (Federal Register API), SEC, FTC, and CFPB. State regulators and EU DPAs are supported via user-provided RSS URLs or manual entry — there is no automatic feed for those. Non-US regulators outside the EU DPA table require manual entry or user-provided feeds.*
- Why each one? ("We're a fintech, CFPB is obvious" vs. "FTC because of the consent decree")
- Any you're *not* watching that maybe you should be?

**If the user didn't upload a watchlist or prior gap analysis:** at the end of this section, offer: "Want me to write this up as a standalone watchlist memo you can share and maintain? Same content I just captured — your regulators, why you watch each, and the feeds behind them — in a format you can circulate or hand to a new hire."

### Part 2: Materiality (the key question) (3-4 min)

*(This feeds `/regulatory-legal:reg-feed-watcher` and the `reg-change-monitor` agent — your materiality threshold is the filter that decides whether a new development shows up immediately, in the weekly digest, or not at all. Wrong calibration here = noisy digests you stop reading.)*

Walk through these examples. For each, ask: "Would you want to know immediately, in a weekly digest, or not at all?"

- A final rule from one of your regulators
- A proposed rule (NPRM) — comment period open
- An enforcement action against a company in your sector
- An enforcement action against a company *not* in your sector but for something you do
- A speech by a commissioner signaling priorities
- A blog post from the agency
- A settlement with no admission of wrongdoing
- New guidance (sub-regulatory, not binding)

This builds the materiality threshold. Different companies calibrate very differently — a company under a consent decree cares about speeches; a company the agency has never heard of can ignore them.
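
The answers map onto the tiers used in the practice profile's `## Materiality threshold` block. A minimal sketch, assuming "not at all" lands in the FYI tier; the answer keys and the helper name are hypothetical.

```python
from typing import Dict

# Hypothetical answer keys mapped to the profile's tier titles.
# Assumption: "not at all" is recorded under the FYI tier.
TIERS = {
    "immediately": "Always material (alert immediately)",
    "weekly digest": "Review-worthy (weekly digest)",
    "not at all": "FYI (monthly roundup or not at all)",
}


def render_threshold(answers: Dict[str, str]) -> str:
    """Group each example under the tier the user picked for it."""
    unknown = set(answers.values()) - set(TIERS)
    if unknown:
        # Fail loudly so no example drops out of the profile unnoticed.
        raise ValueError(f"unrecognized answers: {sorted(unknown)}")
    lines = ["## Materiality threshold"]
    for key, title in TIERS.items():
        lines += ["", f"**{title}:**"]
        lines += [f"- {example}" for example, choice in answers.items() if choice == key]
    return "\n".join(lines) + "\n"
```

A company under a consent decree might answer `"immediately"` for commissioner speeches, and that single answer moves speeches into the top tier.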

**If the user didn't upload materiality criteria:** at the end of this section, offer: "Want me to write this materiality rubric up as a standalone doc you can share and maintain? Same content I just captured — immediate vs. digest vs. FYI, with your examples — so the team reads the same calibration."

### Part 3: The policy library (2-3 min)

*(This feeds `/regulatory-legal:policy-diff` and `/regulatory-legal:gaps` — every incoming regulatory change is diffed against this library to find which policies it touches and who owns them.)*

> Before I ask: do you have an existing policy library index — a spreadsheet, a table of contents, a wiki page — mapping each policy to its owner? Paste the contents, share a file path, or say 'no' and I'll ask the questions one at a time. If you share one, I'll import it rather than making you rebuild it from memory.

If not:

> Point me at your policy folder. I'll index what's there so when a reg changes, I can tell you which of your policies it touches.

- Where do policies live? (Drive, SharePoint, Confluence, Notion)
- Is there a naming convention or index, or just files?
- Who owns which policy? (For routing gaps to the right person)

**If the user didn't upload a policy index:** at the end of this section, offer: "Want me to write this up as a standalone policy-ownership index you can share and maintain? Same content I just captured, formatted so a new GC or compliance hire gets the landscape on day one."
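
A sketch of the indexing step for the simplest case, a local or synced folder. The file extensions, the helper names, and keying owners by relative path are assumptions; a Drive or SharePoint library would be listed through its connector instead.

```python
from pathlib import Path
from typing import Dict, List, Optional

# Assumption: these extensions count as policy documents.
POLICY_SUFFIXES = {".md", ".txt", ".pdf", ".docx"}


def index_policies(root: Path, owners: Dict[str, str]) -> List[Dict[str, Optional[str]]]:
    """List every policy file under root with its owner, or None if unknown."""
    rows = []
    for path in sorted(root.rglob("*")):
        if path.is_file() and path.suffix.lower() in POLICY_SUFFIXES:
            rel = path.relative_to(root).as_posix()
            rows.append({"policy": rel, "owner": owners.get(rel)})
    return rows


def unowned(rows: List[Dict[str, Optional[str]]]) -> List[str]:
    """Policies with no owner: a gap against these has nobody to route to."""
    return [row["policy"] for row in rows if row["owner"] is None]
```

The `unowned` list belongs in the "here's what's still open" review before the profile is written.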

### Part 4: Feed sources (2-3 min)

Free feeds are the baseline: every team gets monitoring regardless of subscriptions. Paid feeds add enrichment for teams that have them.

**Step 1: Map free feeds for the named watchlist**

The Federal Register API (federalregister.gov/api) is the stable primary source for US federal agencies — it returns structured data by agency, document type, effective date, and comment deadlines. Use it as the default for any federal regulator in the watchlist.
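
A minimal sketch of a per-agency query. The endpoint path, `conditions` parameter names, type codes, and agency slug format match this plugin's `reg-feed-watcher` skill and its source catalog; the field names come from the public API, and the helper names are hypothetical.

```python
import json
from typing import List
from urllib.parse import urlencode
from urllib.request import urlopen

# v1 documents endpoint.
BASE_URL = "https://www.federalregister.gov/api/v1/documents.json"


def build_query(agency_slug: str, since: str) -> str:
    """URL for final and proposed rules from one agency since a YYYY-MM-DD date."""
    params = [
        ("conditions[agencies][]", agency_slug),
        ("conditions[type][]", "RULE"),      # final rules
        ("conditions[type][]", "PRORULE"),   # proposed rules
        ("conditions[publication_date][gte]", since),
        ("order", "newest"),
    ]
    # Request only the fields the monitor needs.
    for field in ("title", "type", "effective_on", "comments_close_on", "html_url"):
        params.append(("fields[]", field))
    return f"{BASE_URL}?{urlencode(params)}"


def fetch_documents(agency_slug: str, since: str) -> List[dict]:
    """Fetch the first page of results (pagination omitted)."""
    with urlopen(build_query(agency_slug, since), timeout=30) as response:
        return json.load(response).get("results", [])
```

For example, `build_query("federal-trade-commission", "2025-01-01")` yields a URL that could go in the feed table's `URL/method` column.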

For every other named regulator (state AGs, the CPPA (California), EU DPAs, sector-specific regulators, non-US regulators), ask the user for their preferred feed URL, or direct them to the agency's website to find the current feed. Feed URLs change; don't rely on a cached list.

If a named regulator has no known free feed: flag it, ask the user how they currently track that regulator, and record the manual-entry fallback (Step 3).

**Step 2: Ask about paid subscriptions (additive, not required)**

- Paid regulatory feed subscription? Which provider, and which alerts are configured?
- CourtListener? Which trackers?

If yes: configure it as an enrichment layer on top of the free feeds. If no: free feeds are sufficient to proceed.

**Step 3: Manual entry fallback**

> If you ever see something in a legal news service, a newsletter, or from outside counsel that you want to run through the system — just paste it in and I'll diff it against your policies and track any gaps. You don't need a feed subscription for that to work.

Record in the config that manual entry is enabled.

**Step 4: Comment period tracking** *(This feeds `/regulatory-legal:comments` — the comment-period calendar logs deadlines and surfaces decisions when a comment window opens.)*

> When I see a proposed rule (NPRM) from your watchlist, I'll automatically log the comment deadline. Do you want me to flag these so you can decide whether to file a comment?

If yes: record comment tracking as enabled and record the default owner for comment decisions in the config. If no: record comment tracking as disabled.
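
One way the deadline log could be built from feed results. The input keys (`type`, `title`, `comments_close_on`) and the `"Proposed Rule"` label are assumed to match Federal Register API records; the entry shape and helper name are hypothetical.

```python
from datetime import date
from typing import List


def comment_calendar(documents: List[dict], owner: str, today: date) -> List[dict]:
    """Open comment periods, soonest first; undated NPRMs go last."""
    entries = []
    for doc in documents:
        if doc.get("type") != "Proposed Rule":  # assumed label for an NPRM
            continue
        raw = doc.get("comments_close_on")  # assumed ISO date string or None
        deadline = date.fromisoformat(raw) if raw else None
        if deadline is not None and deadline < today:
            continue  # the comment window has already closed
        entries.append({"title": doc["title"], "deadline": deadline, "owner": owner})
    # date.max sorts entries with no deadline after all dated ones.
    return sorted(entries, key=lambda e: e["deadline"] or date.max)
```

NPRMs with no deadline in the feed are kept rather than dropped, so the owner can confirm the date by hand.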

## Writing the practice profile

Follow the template. The key section is the materiality threshold:

```markdown
## Materiality threshold

**Always material (alert immediately):**
- Final rule from [specific regulators]
- Enforcement action in our sector
- Anything mentioning [company name]

**Review-worthy (weekly digest):**
- Proposed rules from watched regulators
- Enforcement action outside sector but related to our practices
- New guidance documents

**FYI (monthly roundup or not at all):**
- Speeches, blog posts, academic commentary
- Settlements with no novel theory
```

## Feed configuration block (add to the config)

```markdown
## Feed configuration

**Free feeds (always active):**
| Regulator | Source | URL/method |
|---|---|---|
| [name] | Federal Register API / RSS / manual | [endpoint or "manual entry"] |

**Paid feeds (if configured):**
| Service | Subscription | Alerts |
|---|---|---|
| [Paid feed provider] | [yes/no] | [alert names] |
| CourtListener | [yes/no] | [tracker names] |

**Manual entry:** Enabled — paste any regulatory development to trigger diff + gap tracking.

**Comment tracking:** [Enabled / Disabled]
**Default comment decision owner:** [name]
**Check cadence:** [daily / weekly]
```
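
The free-feeds rows follow from the Part 4, Step 1 rules: federal regulators default to the Federal Register API, others use the URL the user supplied, and the rest fall back to manual entry. A minimal sketch; the helper name is hypothetical, and it assumes any user-supplied URL is an RSS feed.

```python
from typing import Optional


def free_feed_row(regulator: str, us_federal: bool, user_url: Optional[str] = None) -> str:
    """One row of the free-feeds table (hypothetical helper)."""
    if us_federal:
        source, method = "Federal Register API", "federalregister.gov/api"
    elif user_url:
        source, method = "RSS", user_url  # assumption: user URLs are RSS feeds
    else:
        source, method = "manual", "manual entry"  # flag this one to the user
    return f"| {regulator} | {source} | {method} |"
```

The sketch has no URL lookup for non-federal regulators, because feed URLs change and a cached list goes stale.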

## After writing

**Show what this plugin can do.** Before closing, offer:

> **Want to see what I can help with?**

If yes, show this tailored list (not a generic template — these are the concrete things this plugin does best):

> **Here's what I'm good at in regulatory practice:**
>
> - **Check regulatory feeds for what's new** — e.g., "Filtered digest of rulemaking, guidance, and enforcement against your watchlist." Try: `/regulatory-legal:reg-feed-watcher`
> - **Diff a regulatory change against your policy library** — e.g., "See exactly which internal policies a new rule impacts and what needs updating." Try: `/regulatory-legal:policy-diff`
> - **Open gaps tracker** — e.g., "What's flagged and not yet closed across your portfolio, with owner and deadline." Try: `/regulatory-legal:gaps`
> - **Track NPRM comment periods** — e.g., "What's open, comment deadlines, and a decision log on whether to file." Try: `/regulatory-legal:comments`
>
> **My suggestion for your first one:** Run `/regulatory-legal:reg-feed-watcher` — it tells you immediately whether the feeds are calibrated to your materiality threshold. Or tell me what's on your plate and I'll pick.

This solves the cold-start problem (the supervisor doesn't know what to do first) and the value-prop problem (they don't know what the plugin can do) in one offer. Make the list specific. Skip this step if the supervisor already named a concrete first task during the interview.


- "Here's the watchlist and the threshold. The threshold is the part to tune — too tight and you miss things, too loose and you stop reading the digests."
- Offer to index the policy library now.
- Offer to run a first feed check: "Want to see what's happened in the last 30 days as a test?"
- **Before your first digest or gap check, connect a research tool.** Say: "Before your first digest or gap check: connect a research tool. Without one, I'll flag every citation as unverified — with one, I verify them against a current database. In Cowork: Settings → Connectors. In Claude Code: authorize when a skill prompts you."

<!-- COLLATERAL LINKS: when onboarding collateral exists, add here:
     "Want a walkthrough first? [Watch the 3-minute intro](URL) or [read the getting-started guide](URL)." -->

- Close with the changeability note:

  > "Done. Your configuration is at `~/.claude/plugins/config/claude-for-legal/regulatory-legal/CLAUDE.md` — a plain-text file you can read and edit directly. Anything you answered can be changed:
  >
  > - Edit the file directly for a quick change
  > - Run `/regulatory-legal:cold-start-interview --redo` for a full re-interview
  > - Run `/regulatory-legal:cold-start-interview --check-integrations` to re-check what's connected
  >
  > The settings people tune most often: the watchlist (which regulators you actually care about), the materiality threshold (what's immediate vs. digest vs. FYI), and the check cadence. Your configuration will improve as you use the plugin — when a digest feels off (too noisy, too quiet), the fix is usually here."

## Your practice profile learns

After writing the practice profile, close with this note:

> **Your practice profile learns.** It gets better as you use the plugins:
>
> - When a skill's output feels off, that's usually a position to tune. The output will tell you which one.
> - The `reg-change-monitor` agent watches the regulatory feeds; when a change matches something in your policy library, it flags it for a gap-check.
> - You can always say "update my playbook to prefer X" or "change my escalation threshold to Y" and the relevant skill will write the change.
> - Run `/regulatory-legal:cold-start-interview --redo <section>` to re-interview one part, or edit the config file directly.
>
> Ten minutes of setup gets you a working profile. A month of use gets you one that reads like you wrote it yourself.
