---
name: comments
description: Review open NPRM comment periods, log decisions, track deadlines. Use when an NPRM has a comment window open and you need to surface deadlines, decide whether to file, or record a filing / not-filing / waived decision (--decide CMT-ID).
argument-hint: "[optional: --decide CMT-ID]"
---

# /comments

## Purpose

Notices of Proposed Rulemaking (NPRMs) have comment deadlines. Whether to file
a comment is an attorney's call; the risk is that the deadline passes with no
decision logged. This skill surfaces open comment periods and records decisions.

## Load context

- `~/.claude/plugins/config/claude-for-legal/regulatory-legal/comment-tracker.yaml` → all tracked NPRMs and their status.
- `~/.claude/plugins/config/claude-for-legal/regulatory-legal/CLAUDE.md` → default comment decision owner.

## Default view — open comment periods

```markdown
## Comment Period Tracker — [date]

### ⏰ Deadline in <14 days

| ID | Regulation | Deadline | Days left | Decision | Owner |
|---|---|---|---|---|---|
| CMT-001 | [name] | [date] | [N] | Undecided | [owner] |

### 🟡 Open (>14 days)

[same table]

### Recently decided

| ID | Regulation | Decision | Rationale |
|---|---|---|---|
| CMT-002 | [name] | Not filing | [reason] |

---

**Total open:** [N]  **Undecided with deadline <30 days:** [N]
```
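
A minimal sketch of how the open-period buckets and footer counts could be computed. `CommentPeriod`, its field names, and `build_view` are hypothetical and are not the `comment-tracker.yaml` schema. In the sketch, "open" means the deadline has not yet passed, and it places a deadline fewer than 14 days out in the urgent bucket.

```python
from dataclasses import dataclass
from datetime import date


@dataclass
class CommentPeriod:
    # Hypothetical record shape; the real schema lives in gap-surfacer.
    id: str
    deadline: date
    decision: str  # "undecided", "filing", "not-filing", or "waived"


def build_view(periods: list[CommentPeriod], today: date) -> dict:
    """Hypothetical helper: bucket periods by calendar days remaining."""
    urgent, later = [], []
    undecided_under_30 = 0
    # Sort so the nearest deadline appears first in each bucket.
    for period in sorted(periods, key=lambda p: p.deadline):
        days_left = (period.deadline - today).days
        undecided = period.decision == "undecided"
        if days_left < 0:
            continue
        # Fewer than 14 days left counts as urgent.
        (urgent if days_left < 14 else later).append(period.id)
        if undecided and days_left < 30:
            undecided_under_30 += 1
    return {
        "urgent": urgent,
        "open": later,
        "total_open": len(urgent) + len(later),
        "undecided_under_30": undecided_under_30,
    }


# Illustrative dates only.
sample = [
    CommentPeriod("CMT-003", date(2025, 3, 28), "undecided"),
    CommentPeriod("CMT-001", date(2025, 3, 10), "undecided"),
]
view = build_view(sample, today=date(2025, 3, 3))
print(view["urgent"], view["open"])  # ['CMT-001'] ['CMT-003']
```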

## Log a decision

```
/regulatory-legal:comments --decide CMT-001
Decision: [filing / not-filing / waived]
Rationale: "[brief — e.g., 'Rule doesn't apply to our model' or 'Filing comment on Section 3']"
```

Record the decision and rationale in the tracker. If the decision is "filing",
prompt the user to set a filing reminder for 5 business days before the comment
deadline, which leaves time for internal review.
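
A minimal sketch of the 5-business-day calculation. `subtract_business_days` and its `holidays` parameter are hypothetical. It assumes business days are Monday through Friday, minus whatever holiday dates the caller supplies.

```python
from datetime import date, timedelta


def subtract_business_days(
    deadline: date, n: int, holidays: frozenset[date] = frozenset()
) -> date:
    """Hypothetical helper: step back n business days from the deadline."""
    day = deadline
    while n > 0:
        day -= timedelta(days=1)
        # Assumption: weekday() 0-4 (Mon-Fri) are business days unless listed
        # in the caller-supplied holiday set.
        if day.weekday() < 5 and day not in holidays:
            n -= 1
    return day


# Illustrative deadline: Thursday, 10 July 2025.
deadline = date(2025, 7, 10)
print(subtract_business_days(deadline, 5))  # 2025-07-03

# Treating Friday, 4 July as a holiday moves the reminder one day earlier.
july_4 = frozenset({date(2025, 7, 4)})
print(subtract_business_days(deadline, 5, july_4))  # 2025-07-02
```

Omitting holidays can shorten the review window, so pass in the calendar the reviewing team actually observes.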

## Notifications

When reg-feed-watcher first detects an NPRM and adds it to the tracker, send a
Slack DM to the comment decision owner if the Slack MCP is configured and
`owner_slack` is set.

- 14 days before the deadline: send a reminder if the decision is still "undecided".
- 3 days before the deadline: send an elevated-urgency reminder if the decision is still "undecided".
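
The reminder rules above can be sketched as a pure check. `reminder_due`, the `sent` set, and the "standard" / "elevated" labels are hypothetical. The sketch assumes the tracker remembers which reminders already went out. It only decides whether a reminder is due; it does not send anything.

```python
from typing import Optional


def reminder_due(days_left: int, decision: str, sent: set[str]) -> Optional[str]:
    """Hypothetical helper: return the reminder level to send, or None."""
    # Decided items and closed comment windows get no reminder.
    if decision != "undecided" or days_left < 0:
        return None
    # Ranges rather than exact days, so a skipped run does not lose a reminder.
    if days_left <= 3:
        level = "elevated"
    elif days_left <= 14:
        level = "standard"
    else:
        return None
    # Assumption: `sent` holds the levels already delivered for this NPRM.
    return None if level in sent else level


print(reminder_due(12, "undecided", set()))         # standard
print(reminder_due(12, "undecided", {"standard"}))  # None
print(reminder_due(2, "undecided", {"standard"}))   # elevated
```

Any resulting message is still subject to the per-send Slack confirmation rule in gap-surfacer.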

## Consequential-action gate (submit a regulatory comment / respond to a regulator)

**Before logging a decision as "filing", and always before producing a comment letter or regulator-response draft for submission:** read `## Who's using this` in `~/.claude/plugins/config/claude-for-legal/regulatory-legal/CLAUDE.md`. If the Role is **Non-lawyer**, present this message:

> Submitting a comment or response to a regulator has legal consequences. It's a public statement of the company's position, it's on the record in the rulemaking or enforcement matter, and positions taken here bind the company and can be used against it in subsequent proceedings. Have you reviewed this with an attorney? If yes, proceed. If no, here's a brief to bring to them:
>
> - The rulemaking or inquiry (regulator, docket, deadline)
> - What the proposed comment/response says and on what sections
> - Open questions and what's unresolved
> - What could go wrong (adverse admissions, inconsistent prior positions, coordination-of-comment concerns with trade associations)
> - What to ask the attorney (should we file at all; should we file jointly through a trade group; are there positions we should not take)
>
> If you need to find a lawyer: your professional regulator's referral service is the fastest starting point (state bar in the US; SRA/Bar Standards Board in England & Wales; Law Society in Scotland/NI/Ireland/Canada/Australia; or your jurisdiction's equivalent).

Do not log a "filing" decision or produce a submission-ready draft past this gate without an explicit yes. Tracking views, deadline reminders, and "not-filing / waived" decisions do not require the gate.
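
A minimal sketch of the gate as a single check. `may_proceed` and the action names are hypothetical. Only an explicit "yes" counts as confirmation.

```python
from typing import Optional

# Hypothetical action names for the two gated operations.
GATED_ACTIONS = {"log-filing", "submission-draft"}


def may_proceed(action: str, role: str, answer: Optional[str]) -> bool:
    """Hypothetical helper: True if the action may continue past the gate."""
    # Views, reminders, and not-filing / waived decisions are never gated.
    if action not in GATED_ACTIONS:
        return True
    # The gate applies when the Role is Non-lawyer.
    normalized_role = role.strip().lower()
    if normalized_role != "non-lawyer":
        return True
    # Only an explicit "yes" to attorney review opens the gate.
    return (answer or "").strip().lower() == "yes"


print(may_proceed("log-waived", "Non-lawyer", None))        # True
print(may_proceed("log-filing", "Non-lawyer", "probably"))  # False
print(may_proceed("log-filing", "Non-lawyer", "Yes"))       # True
```

Silence or a hedged answer is not an explicit yes, so it does not lead to a logged filing.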

---

## What this skill does not do

- Draft the comment letter. That is a separate attorney task.
- Make the filing decision. It tracks the decision; the attorney makes it.
- Monitor post-comment activity. Once a decision is filed, this tracker's job
  is done — follow the rulemaking through `/regulatory-legal:reg-feed-watcher`.

> The `comment-decision` `gap_type` semantics, the per-send Slack confirmation rule, and the `comment-tracker.yaml` schema live in the **gap-surfacer** reference skill. Load it before doing substantive work.
