---
name: customize
description: >
  Guided customization of your regulatory practice profile — change one thing
  without re-running the whole cold-start interview. Adjust watched
  regulators, policy library index, materiality threshold, gap response
  process, feed configuration, or matter workspace paths. Use when the user
  says "change my [thing]", "add a regulator", "update my watchlist", "edit
  my threshold", or "customize".
argument-hint: "[section name, or describe what you want to change]"
---

# /customize

## When this runs

The user typed `/regulatory-legal:customize`. They want to change something
in their regulatory profile — a watched regulator, a materiality threshold,
a feed source — without re-running the whole cold-start interview and
without hand-editing YAML.

## What to do

1. **Read the config.** Read
   `~/.claude/plugins/config/claude-for-legal/regulatory-legal/CLAUDE.md`
   (and `~/.claude/plugins/config/claude-for-legal/company-profile.md` one
   level up). If the plugin config does not exist or still contains
   `[PLACEHOLDER]` values, say:

   > You haven't run setup yet. Run `/regulatory-legal:cold-start-interview`
   > first — customize is for adjusting a profile you already have.

2. **Show the customizable map.** List what's in the profile, grouped, with a
   one-line summary of the current value:

   - **Company / who you are** — name, industry, jurisdictions, stage, practice
     setting *(shared across all 12 plugins — changes flow through
     `company-profile.md`)*
   - **Regulators we watch** — agencies / bodies / SROs / state regulators
     in scope, and which are "leading" (most likely to drive policy
     impact) vs. "monitor"
   - **Policy library** — the internal policies the library indexes, path
     to each, owner per policy
   - **Materiality threshold** — when a regulatory change rises to
     "notable" vs. "report" vs. "digest only"; how this threshold filters
     `/reg-feed-watcher` output
   - **Gap response process** — who triages, SLA per severity, downstream
     owners (policy, product, training)
   - **Feed configuration** — regulator feeds, paid feed
     connectors, cadence of the `/reg-feed-watcher` sweep, digest channel
   - **People** — regulatory counsel, policy owners, comment drafter,
     escalation chain
   - **Workflow** — matter workspaces, open gaps tracker, comment deadline
     tracker, digest publication cadence
   - **Integrations** — regulatory feeds / Slack / document
     storage status, fallbacks

3. **Ask what they want to change.**

   > What would you like to adjust? Pick a section, or describe the change in
   > your own words.

4. **Make the change.** Show the current value, ask for the new value, explain
   what changes downstream, get the user's confirmation, then write it to the
   config.

   Examples of the downstream explanation:
   - *Adding a regulator to the watchlist:* "`/reg-feed-watcher` will sweep this
     regulator on its next run. `/policy-diff` will accept inputs from this
     regulator's rulemaking feed."
   - *Tightening the materiality threshold:* "The `/reg-feed-watcher` digest
     will be shorter: items below the new threshold will drop from the weekly
     digest but stay searchable."
   - *Adding a policy to the library:* "`/policy-diff` will include this policy
     when matching new rules against the library. The comment tracker
     will tag comments affecting this policy."

5. **For shared-profile changes** (company name, industry, jurisdictions,
   practice setting, stage): write to
   `~/.claude/plugins/config/claude-for-legal/company-profile.md` and note:

   > This change affects all 12 plugins — any plugin that reads your
   > jurisdiction footprint now sees [new value].

6. **Close.**

   > Done. Your next output will reflect the change. Anything else? You can
   > run `/regulatory-legal:customize` anytime.
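
The setup check in step 1 comes down to two conditions, sketched here to make
the gate unambiguous. This is a minimal sketch, assuming unfinished values
appear as the literal string `[PLACEHOLDER]`. The path comes from step 1; the
function name `setup_complete` is hypothetical.

```python
import os
from pathlib import Path

# Plugin config path from step 1.
PLUGIN_CONFIG = Path(os.path.expanduser(
    "~/.claude/plugins/config/claude-for-legal/regulatory-legal/CLAUDE.md"
))


def setup_complete(config: Path = PLUGIN_CONFIG) -> bool:
    """Hypothetical helper: True only if customize may proceed."""
    # No config file means the cold-start interview was never run.
    if not config.is_file():
        return False
    # Assumption: unfinished values contain the literal "[PLACEHOLDER]".
    return "[PLACEHOLDER]" not in config.read_text(encoding="utf-8")
```

A `False` result maps to the "You haven't run setup yet" message, whether the
file is missing or only partly filled in.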
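
Steps 4 and 5 decide whether to write and which file to write to. One possible
sketch of that logic follows, assuming a change can be expressed as replacing
one exact string in the profile text. The paths and the shared field list come
from the steps; `target_file`, `apply_change`, and the exactly-one-match rule
are hypothetical.

```python
import os
from pathlib import Path

ROOT = Path(os.path.expanduser("~/.claude/plugins/config/claude-for-legal"))

# Shared-profile fields listed in step 5.
SHARED_FIELDS = {
    "company name", "industry", "jurisdictions", "practice setting", "stage",
}


def target_file(field: str) -> Path:
    """Hypothetical helper: pick the file that owns this field."""
    if field.strip().lower() in SHARED_FIELDS:
        return ROOT / "company-profile.md"
    return ROOT / "regulatory-legal" / "CLAUDE.md"


def apply_change(text: str, old: str, new: str, confirmed: bool) -> str:
    """Hypothetical helper: return the updated profile text."""
    # Without confirmation, the text is returned unchanged.
    if not confirmed:
        return text
    # Assumption: refuse edits that match zero or several places.
    matches = text.count(old)
    if matches != 1:
        raise ValueError(f"expected exactly one match, found {matches}")
    return text.replace(old, new)
```

Requiring a single match keeps one requested change from silently touching
other parts of the profile.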

## Guardrails

- **Never delete a section.** If the user wants to "drop" a regulator,
  offer to mark it `[Monitor only]` and explain that monitoring keeps the
  feed in the archive but pulls it out of the active digest.
- **Flag internal inconsistency.** If the change would make the profile
  inconsistent (e.g., a regulator in scope that covers no jurisdiction in the
  footprint, or a "weekly digest" paired with a materiality threshold that
  yields fewer than one item a quarter), flag the tension.
- **Flag guardrail degradation.** `[verify]` tags on cited regulations,
  source attribution on feed pulls, and the `[review]` flag on gap triage
  are load-bearing; do not remove them. The materiality threshold can be
  adjusted, but lowering it too far turns the digest into noise, so warn the
  user if the change heads in that direction.
- **One change at a time.** Don't re-ask the whole interview.
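
The inconsistency and digest-noise warnings can be sketched as simple checks
on profile values. This assumes each regulator has a known set of covered
jurisdictions and that an estimate of items per quarter is available at the
proposed threshold. The function `tensions`, the cadence table, and the noise
limit of 25 items per digest are hypothetical placeholders, not values from
the profile.

```python
# Assumption: approximate number of digests sent per quarter.
DIGESTS_PER_QUARTER = {"weekly": 13, "monthly": 3}


def tensions(
    regulators: dict[str, set[str]],
    footprint: set[str],
    cadence: str,
    items_per_quarter: float,
    noise_limit: int = 25,  # hypothetical items-per-digest ceiling
) -> list[str]:
    """Hypothetical helper: warnings to show before asking for confirmation."""
    warnings = []
    # A regulator in scope should cover at least one footprint jurisdiction.
    for name, covered in sorted(regulators.items()):
        if not covered & footprint:
            warnings.append(f"{name} covers no jurisdiction in the footprint")
    # Threshold too high: a weekly digest would almost always be empty.
    if cadence == "weekly" and items_per_quarter < 1:
        warnings.append("weekly digest but fewer than one item a quarter")
    # Threshold too low: the average digest exceeds the assumed noise limit.
    if items_per_quarter / DIGESTS_PER_QUARTER[cadence] > noise_limit:
        warnings.append("threshold is low enough that the digest may be noise")
    return warnings
```

These are warnings rather than blocks: the guardrails say to flag the tension,
which leaves the decision with the user.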
