---
name: gap-surfacer
description: >
  Reference: shared gap- and comment-tracker framework backing /regulatory-legal:gaps
  and /regulatory-legal:comments. Tracks open policy gaps with remediation status,
  ingests gaps from policy-diff, surfaces what's open and aging, routes to owners,
  and notifies gap owners via Slack with per-send confirmation. Loaded by the gaps
  and comments skills before doing substantive work.
user-invocable: false
---

# Gap Surfacer

> Owner notifications: on by default. To opt an owner out, leave `owner_slack` empty.

## Per-send confirmation — no exceptions

Before sending ANY Slack message (assignment notice, overdue reminder, bulk notification, status report):

1. Show the user exactly what you're about to send and to whom: "I'm about to send this to [N] people: [preview]."
2. Wait for an explicit yes.
3. If the message contains any citations, deadlines, or compliance conclusions, add: "⚠️ The citations in this message are unverified — I'm not confirming they're current before sending. Do you want me to add a 'verify before acting' line?"
4. Never send without the confirm. Not on a cadence. Not in a batch. Not because it was sent yesterday.

Sending without confirmation is the most irreversible action in this plugin: it delivers content that the plugin's own footer says may be wrong to people who have no way to check it. That combination does not get to skip review.
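
A minimal sketch of the confirmation gate, assuming hypothetical `ask` and `send` callbacks that stand in for the user prompt and the Slack MCP call. The function name and the wording of the verify line are illustrative, not the plugin's actual interface.

```python
from typing import Callable

# The warning is the text from step 3; the verify line is illustrative.
WARNING = (
    "⚠️ The citations in this message are unverified — I'm not confirming "
    "they're current before sending. Do you want me to add a "
    "'verify before acting' line?"
)
VERIFY_LINE = "Verify before acting."


def send_with_confirmation(
    recipients: list[str],
    message: str,
    has_legal_content: bool,
    ask: Callable[[str], str],  # hypothetical: shows text, returns the reply
    send: Callable[[str, str], None],  # hypothetical: delivers one DM
) -> int:
    """Preview, wait for an explicit yes, then send. Returns DMs sent."""

    def preview(text: str) -> str:
        return f"I'm about to send this to {len(recipients)} people: {text}"

    def said_yes(prompt: str) -> bool:
        # Only a literal "yes" counts; silence or anything else is a no.
        return ask(prompt).strip().lower() == "yes"

    if has_legal_content and said_yes(preview(message) + "\n" + WARNING):
        message += "\n" + VERIFY_LINE

    # The final text is previewed separately, so the yes covers what goes out.
    if not said_yes(preview(message) + "\nSend?"):
        return 0
    for recipient in recipients:
        send(recipient, message)
    return len(recipients)
```

Asking the two questions separately keeps a yes to the verify line from being mistaken for permission to send.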

## Matter context

Check `## Matter workspaces` in the practice-level CLAUDE.md. If `Enabled` is `✗` (the default for in-house users), skip the rest of this paragraph: skills use practice-level context and the matter machinery stays invisible. If it is enabled and there is no active matter, ask: "Which matter is this for? Run `/regulatory-legal:matter-workspace switch <slug>` or say `practice-level`." Load the active matter's `matter.md` for matter-specific context and overrides. Write outputs to the matter folder at `~/.claude/plugins/config/claude-for-legal/regulatory-legal/matters/<matter-slug>/`. Never read another matter's files unless `Cross-matter context` is `on`.
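
The branching can be sketched as follows, assuming the two settings have already been parsed from CLAUDE.md into booleans. The function names and the returned labels are hypothetical; only the folder path comes from this file.

```python
from pathlib import PurePosixPath
from typing import Optional

MATTERS = PurePosixPath(
    "~/.claude/plugins/config/claude-for-legal/regulatory-legal/matters"
)


def resolve_context(
    enabled: bool, active_slug: Optional[str]
) -> tuple[str, Optional[PurePosixPath]]:
    """Return a hypothetical action label and the matter folder, if any."""
    if not enabled:
        return "practice-level", None
    if not active_slug:
        return "ask-user", None
    return "matter", MATTERS / active_slug


def may_read(active_slug: str, target_slug: str, cross_matter_on: bool) -> bool:
    """Other matters' files are off limits unless cross-matter context is on."""
    return target_slug == active_slug or cross_matter_on
```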

---

## Purpose

Gaps get found and then forgotten. This skill tracks them until they're closed
and notifies the people responsible for closing them.

## The tracker

The tracker lives at `~/.claude/plugins/config/claude-for-legal/regulatory-legal/gap-tracker.yaml`.

> **Note on comment-tracker.yaml:** `~/.claude/plugins/config/claude-for-legal/regulatory-legal/comment-tracker.yaml` is a sibling file owned by the comments skill. It is written by reg-feed-watcher (which logs NPRMs automatically) and by the comments skill (which tracks user-initiated comment decisions). This skill does not read or cross-reference it. If you modify the comment-tracker schema, update both of those skills.

Each entry in gap-tracker.yaml follows this shape:

```yaml
gaps:
  - id: GAP-001
    requirement: "[what the reg requires]"
    regulation: "[name + cite]"
    policy_affected: "[name or 'new policy needed']"
    gap_type: "partial"  # none | partial | full | new-policy | watch | comment-decision
    owner: "[name from policy index]"
    owner_slack: "[Slack user ID or handle, if known]"
    opened: 2026-03-01
    due: 2026-06-01  # reg effective date, internal deadline, or comment deadline
    status_verified: true  # false if upstream policy-diff could not confirm the rule is in force; unverified items never hit 🔴 Overdue
    status: "open"  # open | in-progress | closed | risk-accepted
    notified: false  # set to true after assignment notification sent
    resolution: ""  # filled on close
```

**Never classify a gap as Overdue on an unverified rule.** The 🔴 Overdue classification means "we missed a binding deadline." A rule's status is unverified when policy-diff set `status_verified: false`, or when the rule is more than 12 months old or past its applicability date and nobody has confirmed it is still current. In that case the deadline may not be binding. Label the item 🟡 "Review needed" and note: "If this rule is in force as published, this would be overdue by [N] days. Verify rule status before escalating." Route unverified-rule items to `watch`, not to the active overdue/due-soon buckets; the `watch` revisit cadence forces a rule-status check before the item can re-surface as a compliance gap.
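
One way to express this check, as a sketch. It assumes "12 months" means 365 days, and the `published`, `applicable`, and `currency_confirmed` inputs are hypothetical (they are not tracker fields).

```python
from datetime import date


def rule_is_verified(
    status_verified: bool,
    published: date,  # hypothetical input
    applicable: date,  # hypothetical input
    currency_confirmed: bool,  # hypothetical input
    today: date,
) -> bool:
    """False if policy-diff flagged the rule, or it needs an unmet recheck."""
    if not status_verified:
        return False
    # Assumption: 12 months is approximated as 365 days.
    needs_recheck = (today - published).days > 365 or today > applicable
    return currency_confirmed or not needs_recheck


def label_past_due(due: date, today: date, verified: bool) -> tuple[str, str]:
    """Return (label, note); both are empty if the due date has not passed."""
    days = (today - due).days
    if days <= 0:
        return "", ""
    if verified:
        return "🔴 Overdue", ""
    note = (
        f"If this rule is in force as published, this would be overdue by "
        f"{days} days. Verify rule status before escalating."
    )
    return "🟡 Review needed", note
```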

**`gap_type` semantics:**

| Value | Meaning | Typical reminder cadence |
|---|---|---|
| `none` | Policy already covers the requirement. Logged for audit trail only. Should be rare — if most entries are `none`, the diff is probably running against the wrong policy. | No auto-reminder. |
| `partial` | Policy addresses the topic but doesn't fully cover the new requirement. Needs an amendment. | 30 days before due. |
| `full` | Policy contradicts or silently omits the new requirement. Needs a rewrite or new section. | 30 days before due. |
| `new-policy` | No existing policy covers this. Policy needs to be drafted. | 30 days before due. |
| `watch` | Forward-looking item — ANPR, RFI, proposed rule not yet final. No compliance obligation today; policy work waits for the final rule. `due:` is a revisit date (typically the NPRM expected date or a one-year horizon), not a compliance deadline. | No auto-reminder; re-evaluate when an NPRM drops or at the revisit date. |
| `comment-decision` | Pre-rulemaking comment decision pending — ANPR or NPRM where the team is deciding whether to file a comment. `due:` is the comment deadline. | 21 days before due (tighter than compliance gaps because comment-drafting windows are short). |

A `watch` or `comment-decision` entry is not a compliance gap. It's a tracking artifact for pre-rule items that the watch skill and comments skill produce. Surface these entries in their own bucket of the status report so counsel reading at 7am can tell at a glance which items are "fix this before a regulator notices" and which are "keep an eye on this."

## Modes

### Mode 1: Ingest from policy-diff

When policy-diff finds gaps, append them to gap-tracker.yaml. De-dupe first: the
same requirement against the same policy is the same gap, so don't add it twice.
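
A minimal sketch of the de-dupe step, assuming the tracker's `gaps` list is already loaded as dicts. The `ingest` helper, the text normalization, and sequential ID assignment are assumptions; the field names come from the tracker schema.

```python
def _norm(text: str) -> str:
    # Assumption: ignore only case and whitespace differences.
    return " ".join(text.lower().split())


def _key(gap: dict) -> tuple[str, str]:
    return _norm(gap["requirement"]), _norm(gap["policy_affected"])


def ingest(tracker: list[dict], found: list[dict]) -> list[dict]:
    """Append unseen gaps to the tracker in place; return the new entries."""
    seen = {_key(gap) for gap in tracker}
    # Assumption: IDs are sequential and shaped like GAP-001.
    next_num = max((int(g["id"].split("-")[1]) for g in tracker), default=0) + 1
    added = []
    for gap in found:
        key = _key(gap)
        if key in seen:
            continue
        seen.add(key)  # also catches duplicates within the same batch
        entry = {
            **gap,
            "id": f"GAP-{next_num:03d}",
            "status": "open",
            "notified": False,
            "resolution": "",
        }
        tracker.append(entry)
        added.append(entry)
        next_num += 1
    return added
```

String matching misses a requirement that has been reworded, so near-matches still need a read-through before they're logged as new.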

**After ingesting, notify the owner:**

If Slack MCP is available and `owner_slack` is set, send a Slack DM to the gap owner, but only after the per-send confirmation described at the top of this file. Preview the message to the user, wait for an explicit yes, then send:

```
📋 New compliance gap assigned to you

Gap: [GAP-ID] — [requirement, one sentence]
Regulation: [name + link]
Policy affected: [policy name or "new policy needed"]
Due: [reg effective date]

View full gap tracker: /regulatory-legal:gaps
```

Set `notified: true` in the tracker entry after sending.

If Slack MCP is not available: note in the status report that owner notification
was not sent and flag for manual follow-up.
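
The notification branches might look like this sketch. `confirm_and_send` is a hypothetical callback that runs the per-send confirmation and returns True only if the DM actually went out; the returned status strings are also illustrative.

```python
from typing import Callable


def notify_owner(
    gap: dict,
    slack_available: bool,
    confirm_and_send: Callable[[str, str], bool],  # hypothetical callback
) -> str:
    """Return an illustrative status string for the status report."""
    if gap["notified"]:
        return "already notified"
    if not slack_available:
        return "not sent: manual follow-up needed"
    if not gap.get("owner_slack"):
        return "not sent: owner_slack is empty"
    message = (
        "📋 New compliance gap assigned to you\n\n"
        f"Gap: {gap['id']} — {gap['requirement']}\n"
        f"Regulation: {gap['regulation']}\n"
        f"Policy affected: {gap['policy_affected']}\n"
        f"Due: {gap['due']}\n\n"
        "View full gap tracker: /regulatory-legal:gaps"
    )
    if not confirm_and_send(gap["owner_slack"], message):
        return "not sent: user did not confirm"
    gap["notified"] = True  # set only after the send
    return "sent"
```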

### Mode 2: Status report

```markdown
[WORK-PRODUCT HEADER — per plugin config ## Outputs — differs by role; see `## Who's using this`]

## Open Gaps — [date]

### Bottom line

[N gaps need action by [date] — top 3: X, Y, Z]

### 🔴 Overdue

| ID | Requirement | Policy | Owner | Due | Days over |
|---|---|---|---|---|---|

### 🟠 Due in <30 days

[same]

### 🟡 Open

[same]

### 👀 Watch items (forward-looking — pre-rule)

[Pre-rule tracking — `watch` and `comment-decision` entries. These are not
compliance gaps. Surface separately so the overdue / due-soon bands contain
only real compliance deadlines.]

| ID | Item | Type (ANPR/NPRM/RFI) | Comment deadline | Owner |
|---|---|---|---|---|

### In progress

[same]

### Recently closed

[last 5, with resolution]

---

**Oldest open gap:** [ID], [N] days
**Gaps by owner:** [breakdown]
**Owner notifications sent:** [N] / [N total gaps]

---

**Next step for each open gap:** `/regulatory-legal:policy-redraft` produces a marked-up policy redraft with `[verify]` tags and a change summary. It's a proposal for the policy owner's review — not a direct edit to source documents.

---

**Verify citations before relying on them.** Regulation citations in this tracker were AI-generated upstream (by reg-feed-watcher and policy-diff) and have not been checked against a primary source. Before closing or risk-accepting a gap — or citing one in an attestation, board report, or regulator response — confirm the underlying rule against Westlaw, your firm's research platform, or the issuing authority's website. AI-generated regulatory citations are sometimes fabricated, misquoted, or stale. Source tags carried forward from upstream (e.g., `[Federal Register]`, `[web search — verify]`) show where each citation originated; `verify` tags carry higher fabrication risk and should be checked first. Never strip the tags when surfacing gaps.
```
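
A sketch of how entries could be sorted into those report sections. The precedence is partly an assumption: it lets deadline bands win over "In progress" and leaves `none` entries out of the report as audit-trail only. `report_section` is a hypothetical helper, and `due` is assumed to be parsed into a `date`.

```python
from datetime import date
from typing import Optional


def report_section(gap: dict, today: date) -> Optional[str]:
    """Return the report section for a gap, or None to leave it out."""
    if gap["status"] == "risk-accepted":
        return None  # stays in the tracker, drops out of this report
    if gap["status"] == "closed":
        return "Recently closed"  # caller keeps only the last 5
    if gap["gap_type"] == "none":
        return None  # assumption: audit trail only
    if gap["gap_type"] in ("watch", "comment-decision"):
        return "Watch items"
    if not gap["status_verified"]:
        return "Watch items"  # unverified rules never reach deadline bands
    days_left = (gap["due"] - today).days
    if days_left < 0:
        return "Overdue"
    if days_left < 30:
        return "Due in <30 days"
    # Assumption: only entries outside both deadline bands land here.
    return "In progress" if gap["status"] == "in-progress" else "Open"
```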

### Config-dependent fallbacks

This skill reads gap-response owners and the escalation path from `~/.claude/plugins/config/claude-for-legal/regulatory-legal/CLAUDE.md`. When a value it needs is empty or still `[PLACEHOLDER]`:

- **Gap-response triager missing:** leave assignment open and append to the output: "No triager is set in `## Gap response process`. Assign one with `/regulatory-legal:cold-start-interview --redo` or by editing `~/.claude/plugins/config/claude-for-legal/regulatory-legal/CLAUDE.md` so new gaps get routed."
- **Owner unknown for a newly-ingested gap (no owner in policy library):** log the gap with `owner: [unassigned]` and append: "[N] gaps were ingested without an owner because the policy library doesn't name one for the affected policy. Fill in the Owner column in the policy library to route them."
- **Escalation path missing for an overdue material gap:** still report it as overdue, and append: "No escalation path is set for material overdue gaps. Configure it with `/regulatory-legal:cold-start-interview --redo` or by editing `~/.claude/plugins/config/claude-for-legal/regulatory-legal/CLAUDE.md`."

Say nothing about config when the values are populated.
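
The three fallbacks can be sketched as a function that returns only the notes that apply. The parameter names are hypothetical and the notes are shortened from the full wording in the list.

```python
from typing import Optional


def is_missing(value: Optional[str]) -> bool:
    # A value is missing when it is empty or still "[PLACEHOLDER]".
    text = (value or "").strip()
    return text == "" or text == "[PLACEHOLDER]"


def config_notes(
    triager: Optional[str],
    escalation_path: Optional[str],
    unowned_count: int,
    has_overdue_material_gap: bool,
) -> list[str]:
    """Return shortened fallback notes; empty when config is populated."""
    notes = []
    if is_missing(triager):
        notes.append("No triager is set.")
    if unowned_count > 0:
        notes.append(f"{unowned_count} gaps were ingested without an owner.")
    # The escalation note matters only when a material gap is overdue.
    if has_overdue_material_gap and is_missing(escalation_path):
        notes.append("No escalation path is set for material overdue gaps.")
    return notes
```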

**Due-date reminder logic (runs during status report and scheduled agent):**

Reminder cadence is a function of `gap_type` — compliance gaps get a 30-day heads-up, comment-decision items get 21 days (tighter because the drafting window is shorter), watch items get no auto-reminder (re-evaluate when an NPRM drops).

For each gap with status "open" or "in-progress":
- `partial`, `full`, `new-policy`, `none`: if due date is within 30 days and a reminder has not been sent in the last 7 days, PREVIEW a Slack DM (subject "⏰ Reminder: compliance gap due in [N] days") and wait for per-send confirm before sending.
- `comment-decision`: if comment deadline is within 21 days and a reminder has not been sent in the last 7 days, PREVIEW a Slack DM (subject "💬 Comment-decision deadline in [N] days") and wait for per-send confirm before sending.
- `watch`: no auto-reminder. Revisit when the tracker is reviewed or an NPRM is logged for the same regulation.
- If due date has passed on a compliance gap: flag as overdue in the report and PREVIEW a Slack DM — wait for per-send confirm before sending.
- If comment deadline has passed on a `comment-decision` item and no comment was filed: flag as overdue, PREVIEW a Slack DM (wait for per-send confirm), and ask the owner to update to `risk-accepted` (deliberate no-comment) or `closed` (comment filed) with a note.
- Record reminder timestamps in the tracker to avoid repeat nags.
- Batch reminders still require per-send confirm — previewing "you're about to send 12 DMs" and waiting for yes counts; silently firing a batch does not.
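
A minimal sketch of the reminder check, using the cadences from the reminder list above (so `watch` never triggers one). `last_reminded` is a hypothetical field name for the reminder timestamp, and the function only decides whether to preview a DM; it never sends.

```python
from datetime import date

# Days before `due` at which reminders start; `watch` gets none.
WINDOW_DAYS = {"partial": 30, "full": 30, "new-policy": 30, "none": 30, "comment-decision": 21}
COOLDOWN_DAYS = 7


def should_preview_reminder(gap: dict, today: date) -> bool:
    """True if a reminder DM should be previewed for confirmation."""
    if gap["status"] not in ("open", "in-progress"):
        return False
    window = WINDOW_DAYS.get(gap["gap_type"])
    if window is None:
        return False
    # Unverified-rule items are routed to watch.
    if not gap["status_verified"]:
        return False
    last = gap.get("last_reminded")  # hypothetical field name
    if last is not None and (today - last).days < COOLDOWN_DAYS:
        return False
    # A past-due item has negative days left, so it also passes this test.
    return (gap["due"] - today).days <= window
```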

### Consequential-action gate (certify compliance)

**Before closing a gap as resolved, or producing any output that certifies compliance with a regulatory requirement (internal attestation, board report, audit response, regulator response):** read `## Who's using this` in `~/.claude/plugins/config/claude-for-legal/regulatory-legal/CLAUDE.md`. If the Role is **Non-lawyer**, show the user this:

> Certifying compliance — or closing a gap as resolved — has legal consequences. The certification can be used against the company if it's later shown to be wrong, and premature closure leaves exposure unaddressed. Have you reviewed this with an attorney? If yes, proceed. If no, here's a brief to bring to them:
>
> - The gap (requirement, source, what the policy diff found)
> - What the proposed resolution does and does not cover
> - Any residual gap or ambiguity
> - Open questions and what's unresolved
> - What could go wrong (overbroad certification, unresolved residual obligation, inconsistent prior position)
> - What to ask the attorney (is this truly closed; should we risk-accept with rationale instead; do we need outside-counsel concurrence)
>
> If you need to find a lawyer: your professional regulator's referral service is the fastest starting point (state bar in the US; SRA/Bar Standards Board in England & Wales; Law Society in Scotland/NI/Ireland/Canada/Australia; or your jurisdiction's equivalent).

Do not mark a gap closed or produce a compliance certification past this gate without an explicit yes. Status reports and tracking views do not require the gate.
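
As a sketch, the gate reduces to a small decision function. The action names and return values are hypothetical, and it assumes the gate applies only when the Role is Non-lawyer.

```python
# Hypothetical action names for the outputs that need the gate.
GATED_ACTIONS = {
    "close-gap",
    "internal-attestation",
    "board-report",
    "audit-response",
    "regulator-response",
}


def gate_decision(role: str, action: str, attorney_review_reply: str = "") -> str:
    """Return "proceed" or "stop-and-brief" (hypothetical labels)."""
    if action not in GATED_ACTIONS:
        return "proceed"  # e.g. status reports and tracking views
    if role != "Non-lawyer":
        return "proceed"  # assumption: gate is for Non-lawyer only
    if attorney_review_reply.strip().lower() == "yes":
        return "proceed"
    # No reply, or anything short of an explicit yes, stops the action.
    return "stop-and-brief"
```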

### Mode 3: Close a gap

```
/regulatory-legal:gaps --close GAP-001
Resolution: "Policy updated v2.3, approved [date]"
```

After the consequential-action gate is cleared, sets status to `closed` and records the resolution and close date.
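
A possible shape for that update, assuming a hypothetical `closed` field for the close date and a `gate_cleared` flag supplied by the consequential-action gate.

```python
from datetime import date


def close_gap(gap: dict, resolution: str, gate_cleared: bool, today: date) -> None:
    """Mark a gap closed in place; refuse without the gate or a note."""
    if not gate_cleared:
        raise PermissionError("consequential-action gate not cleared")
    if not resolution.strip():
        raise ValueError("closing requires a resolution note")
    gap["status"] = "closed"
    gap["resolution"] = resolution
    gap["closed"] = today.isoformat()  # hypothetical field name
```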

### Mode 4: Risk-accept a gap

Sometimes the answer is "we're not going to fix this." That's a valid decision,
but it should be documented.

```
/regulatory-legal:gaps --accept GAP-002
Rationale: "Requirement applies only to [condition we don't meet]. Revisit if [trigger]."
Accepted by: [name with authority]
```

Sets status to `risk-accepted`. The gap stays in the tracker (not deleted) but
falls out of the open-gaps report.
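
A short sketch showing that acceptance changes the status without deleting the entry. The `rationale` and `accepted_by` field names and both helpers are hypothetical.

```python
def accept_gap(gap: dict, rationale: str, accepted_by: str) -> None:
    """Risk-accept a gap in place; both a rationale and a name are required."""
    if not rationale.strip() or not accepted_by.strip():
        raise ValueError("risk acceptance needs a rationale and an approver")
    gap["status"] = "risk-accepted"
    gap["rationale"] = rationale  # hypothetical field name
    gap["accepted_by"] = accepted_by  # hypothetical field name


def open_gaps(tracker: list[dict]) -> list[dict]:
    """Filter for the open-gaps view; the tracker itself is left intact."""
    return [g for g in tracker if g["status"] in ("open", "in-progress")]
```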

## Integration: reg-change-monitor agent

The agent's digest includes the gap count and oldest-open-gap age. If anything
goes overdue, that goes at the top of the digest. The agent also runs the
due-date reminder check and sends any outstanding Slack notifications.
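
The gap portion of the digest could be assembled as in this sketch. The line wording and the `digest_lines` helper are hypothetical, and it assumes the count covers only active compliance gaps.

```python
from datetime import date

COMPLIANCE_TYPES = {"partial", "full", "new-policy"}
OVERDUE_TYPES = COMPLIANCE_TYPES | {"comment-decision"}


def digest_lines(gaps: list[dict], today: date) -> list[str]:
    """Overdue items first, then the gap count and oldest-gap age."""
    # Assumption: watch, comment-decision, and none entries are not counted.
    active = [
        g for g in gaps
        if g["status"] in ("open", "in-progress")
        and g["gap_type"] in COMPLIANCE_TYPES
    ]
    # Only verified rules can be reported as overdue. A comment-decision item
    # past its deadline with no comment filed is overdue too.
    lines = [
        f"Overdue: {g['id']} ({(today - g['due']).days} days)"
        for g in gaps
        if g["status"] in ("open", "in-progress")
        and g["gap_type"] in OVERDUE_TYPES
        and g["status_verified"] and g["due"] < today
    ]
    lines.append(f"Open gaps: {len(active)}")
    if active:
        oldest = min(active, key=lambda g: g["opened"])
        age = (today - oldest["opened"]).days
        lines.append(f"Oldest open gap: {oldest['id']}, {age} days")
    return lines
```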

## Close with the next-steps decision tree

End with the next-steps decision tree per CLAUDE.md `## Outputs`. Customize the options to what this skill just produced — the five default branches (draft the X, escalate, get more facts, watch and wait, something else) are a starting point, not a lock-in. The tree is the output; the lawyer picks.

If the tracker surfaced more than ~10 open gaps, or any time the user asks: offer the dashboard (see CLAUDE.md `## Outputs → Dashboard offer for data-heavy outputs`). Shape the offer for this output — counts by severity, a timeline of gaps by due date, and a sortable grid with owner, status, and last-touched date.

## What this skill does not do

- Close gaps on its own. Closing requires the resolution note and the human
  action that the note describes.
- Send Slack notifications if the Slack MCP is not configured. Falls back to
  flagging in the status report.
- Send more than one reminder per 7-day period per gap. Nag once, not constantly.
