---
name: gaps
description: Open gaps tracker showing what's flagged and not yet closed. Use when the user asks "what gaps are open", "gap tracker", or "remediation status", or wants to close (--close GAP-ID) or risk-accept (--accept GAP-ID) a tracked gap.
argument-hint: "[optional: --close GAP-ID | --accept GAP-ID]"
---

# /gaps

1. Read the gap tracker at `~/.claude/plugins/config/claude-for-legal/regulatory-legal/gap-tracker.yaml`.
2. If `--close GAP-ID`: mark that gap closed and record a resolution note.
3. If `--accept GAP-ID`: record the risk-acceptance rationale and the acceptor, then set the gap's status to risk-accepted.
4. Otherwise: report open gaps by age and materiality.
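
The branching in steps 2 to 4 can be sketched as follows, assuming the tracker has already been loaded into a list of dicts. The field names (`id`, `status`, `opened`, `resolution`) and the status values come from the tracker schema in the gap-surfacer skill. The function `run_gaps`, the oldest-first sort order, and the sample gaps are hypothetical. The sketch leaves out YAML reading and writing, materiality, the recording of the close date, rationale, and acceptor, owner notifications, and the consequential-action gate.

```python
from datetime import date


def run_gaps(gaps, args, note=None, rationale=None, acceptor=None):
    """Hypothetical dispatcher; field names follow the gap-surfacer tracker schema."""
    if args and args[0] in ("--close", "--accept"):
        if len(args) != 2:
            raise ValueError(f"{args[0]} needs exactly one GAP-ID")
        mode, gap_id = args
        gap = next((g for g in gaps if g["id"] == gap_id), None)
        if gap is None:
            raise KeyError(f"no tracked gap {gap_id}")

        if mode == "--close":
            # Step 2: closing requires a resolution note.
            if not note:
                raise ValueError("closing a gap needs a resolution note")
            gap.update(status="closed", resolution=note)
        else:
            # Step 3: accepting requires both a rationale and an acceptor.
            if not (rationale and acceptor):
                raise ValueError("accepting needs a rationale and an acceptor")
            gap.update(status="risk-accepted")
        return [gap]

    # Step 4: gaps that are not closed or risk-accepted, oldest first.
    open_gaps = [g for g in gaps if g["status"] in ("open", "in-progress")]
    return sorted(open_gaps, key=lambda g: g["opened"])


if __name__ == "__main__":
    # Hypothetical sample entries, for illustration only.
    tracker = [
        {"id": "GAP-001", "status": "open", "opened": date(2024, 3, 1)},
        {"id": "GAP-002", "status": "open", "opened": date(2024, 1, 15)},
        {"id": "GAP-003", "status": "open", "opened": date(2024, 3, 1)},
    ]
    print([g["id"] for g in run_gaps(tracker, [])])  # ['GAP-002', 'GAP-001', 'GAP-003']
    run_gaps(tracker, ["--close", "GAP-002"], note="Policy updated")
    print([g["id"] for g in run_gaps(tracker, [])])  # ['GAP-001', 'GAP-003']
```

Checking for the note, rationale, and acceptor before the update means a gap cannot leave the open list without a stated reason.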

> Load the **gap-surfacer** reference skill before doing substantive work. It holds the detailed tracker schema, the status-report format, the owner-notification logic (per-send confirmation, no exceptions), the reminder cadence, the close and risk-accept modes, and the consequential-action gate.
