---
name: matter-workspace
description: Manage matter workspaces — create, list, switch, close, or detach the active matter (practice-level). Use when working across multiple clients or matters and you need to keep one engagement's context separate from another, or when a substantive skill needs to know which matter it's working in.
argument-hint: "<new | list | switch | close | none> [slug]"
---

# /matter-workspace

Practitioners work across multiple clients and matters. A matter workspace keeps one client or engagement's context separate from every other. This skill manages those workspaces.

## Subcommands

- `/regulatory-legal:matter-workspace new <slug>` — create a new matter workspace, run a short intake, write `matter.md`
- `/regulatory-legal:matter-workspace list` — list matters with status and active flag
- `/regulatory-legal:matter-workspace switch <slug>` — set the active matter
- `/regulatory-legal:matter-workspace close <slug>` — archive a matter (move to `~/.claude/plugins/config/claude-for-legal/regulatory-legal/matters/_archived/`, never delete)
- `/regulatory-legal:matter-workspace none` — detach from any active matter, work at practice-level only

## Instructions

1. Read `~/.claude/plugins/config/claude-for-legal/regulatory-legal/CLAUDE.md` — confirm the `## Matter workspaces` section is populated. If `Enabled` is `✗`, tell the user: "Matter workspaces are off — you're configured as an in-house practice with one client, so the plugin works from practice-level context automatically. If you actually work across multiple clients, re-run `/regulatory-legal:cold-start-interview --redo` and select a private-practice setting. Otherwise, you don't need `/matter-workspace` at all." Don't error — the disabled state is the expected one for in-house users.
2. Follow the storage layout and subcommand logic below.
3. Dispatch on the first token of `$ARGUMENTS`:
   - `new` → run the intake interview, write `~/.claude/plugins/config/claude-for-legal/regulatory-legal/matters/<slug>/matter.md`, seed `history.md` and `notes.md`.
   - `list` → enumerate `~/.claude/plugins/config/claude-for-legal/regulatory-legal/matters/*/matter.md`, print a table, mark the active matter.
   - `switch` → update the `Active matter:` line in the practice-level CLAUDE.md.
   - `close` → log the close date in `history.md`, then move `~/.claude/plugins/config/claude-for-legal/regulatory-legal/matters/<slug>/` to `~/.claude/plugins/config/claude-for-legal/regulatory-legal/matters/_archived/<slug>/`. If it was the active matter, reset `Active matter:` as `none` does.
   - `none` → set `Active matter:` to `none — practice-level context only`.
4. Show the user what will change and get confirmation before writing.

## Notes

- The skill never reads across matters unless `Cross-matter context` is `on` in the practice-level CLAUDE.md.
- Archiving is not deletion — closed matters remain readable for retention/conflicts purposes.
- Slugs are lowercase with hyphens. If a slug is reused across archived and active, the archived one is preserved under `_archived/<slug>/`.

---

Multi-client practitioners (private practice: solo, small firm, large firm) work across many matters. Context from one must not leak into another. This skill is the thin file-management layer that keeps them separate.

**Default state is off.** In-house users run at practice level only and do not need matter workspaces. Workspaces are turned on at cold-start for private-practice users, or by editing `## Matter workspaces` in the practice-level CLAUDE.md. If `Enabled` is `✗`, this skill runs no subcommand; it explains the disabled state and suggests `/regulatory-legal:cold-start-interview --redo` for users who actually need matter isolation.

## Storage layout

All matter data lives under:

```
~/.claude/plugins/config/claude-for-legal/regulatory-legal/
├── CLAUDE.md                       # practice-level profile
└── matters/
    ├── <slug>/
    │   ├── matter.md               # client, counterparty, matter type, key facts, overrides
    │   ├── history.md              # dated log of events, decisions, drafts, reviews
    │   ├── notes.md                # free-form working notes
    │   └── outputs/                # skill outputs for this matter (optional subfolder)
    └── _archived/
        └── <slug>/                 # closed matters — readable but not active
```

Slugs are lowercase with hyphens. Examples: `acme-msa-2026`, `zenith-renewal`, `vendor-xyz-nda`.
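
One way to check the slug rule is a single pattern. This sketch allows lowercase letters, hyphens, and digits (as in `acme-msa-2026`); `is_valid_slug` is a hypothetical name.

```python
import re

# Lowercase letters, digits, and hyphens.
SLUG_PATTERN = re.compile(r"[a-z0-9-]+")


def is_valid_slug(slug: str) -> bool:
    """Hypothetical helper: True only if the whole string matches the pattern."""
    return SLUG_PATTERN.fullmatch(slug) is not None
```

Because the slug becomes a folder name, the pattern also rejects `_archived` and anything containing `/` or `..`.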

## Active matter is in the practice CLAUDE.md

The `Active matter:` line under `## Matter workspaces` in the practice-level CLAUDE.md is the single source of truth. Switching a matter edits that line. There is no separate state file.
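
A skill that needs to know the active matter could read it as in this sketch. The sketch accepts the label with or without bold markers; `active_matter` is a hypothetical name.

```python
import re
from typing import Optional

LABEL = re.compile(r"(?:\*\*)?Active matter:(?:\*\*)?")
# A bare "none", and the value written by the `none` subcommand
# (\u2014 is the dash in that string).
DETACHED = {"none", "none \u2014 practice-level context only"}


def active_matter(claude_md: str) -> Optional[str]:
    """Hypothetical helper: return the active slug, or None when detached."""
    in_section = False
    for line in claude_md.splitlines():
        if line.startswith("## "):
            # Track whether the current line is under "## Matter workspaces".
            in_section = line.strip() == "## Matter workspaces"
        elif in_section and LABEL.match(line):  # plain or bold label
            value = line[LABEL.match(line).end():].strip()
            return None if value in DETACHED else value
    raise ValueError("no 'Active matter:' line under '## Matter workspaces'")
```

Comparing against the full detached strings keeps a slug that merely starts with `none` from being misread as detached.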

## Subcommand logic

### `new <slug>`

1. Confirm that neither `matters/<slug>/` nor `matters/_archived/<slug>/` already exists. If either does, ask the user to pick a different slug.
2. Run the intake interview:
   - **Client** (the party we represent, or the internal business unit if in-house)
   - **Counterparty** (the other side — may be multiple)
   - **Matter type** (read the plugin's practice profile for typical categories; for regulatory-legal: rulemaking | comment period | gap remediation | agency inquiry | enforcement response | standing topic | other)
   - **Confidentiality level** (standard | heightened | clean-team; heightened calls for extra care in cross-matter settings)
   - **Key facts** (2–5 sentences: what this matter is about, who the stakeholders are, what's at stake)
   - **Matter-specific overrides to the practice playbook** (e.g., "client requires a 24-month limitation-of-liability (LoL) cap, not 12", "counterparty is a strategic partner, so use a relationship-preserving tone")
   - **Related matters** (slugs of any connected matters)
3. Write `matters/<slug>/matter.md` using the template below.
4. Seed `matters/<slug>/history.md` with a single "Opened" entry.
5. Create an empty `matters/<slug>/notes.md`.
6. Do **not** auto-switch to the new matter. Ask: "Want to switch to `<slug>` now? (`/regulatory-legal:matter-workspace switch <slug>`)"
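
The file operations in these steps can be sketched as below. The sketch assumes the intake is finished, the user has confirmed the write, and `matter.md` is already rendered from the template. `create_matter` and its parameters are hypothetical; `root` stands for the plugin config folder and `title` for the text after `# History:`.

```python
from datetime import date
from pathlib import Path


def create_matter(root: Path, slug: str, title: str, matter_md: str, today: date) -> Path:
    """Hypothetical helper: create matters/<slug>/ and its three files."""
    matters = root / "matters"
    folder = matters / slug
    # Refuse a slug that is taken by an active or an archived matter.
    for taken in (folder, matters / "_archived" / slug):
        if taken.exists():
            raise FileExistsError(f"slug already used: {taken}")

    folder.mkdir(parents=True)
    # Assumption: matter_md is the template already filled in from the intake.
    (folder / "matter.md").write_text(matter_md, encoding="utf-8")
    # Seed the log with its header and a single "Matter opened" entry.
    history = (
        f"# History: {title}\n\n"
        "Append-only event log. Most recent at top.\n\n---\n\n"
        f"## {today.isoformat()} \u2014 Matter opened\n\n"
        f"Intake completed. Slug: `{slug}`. Status: active.\n"
    )
    (folder / "history.md").write_text(history, encoding="utf-8")
    (folder / "notes.md").touch()  # empty file
    return folder
```

The function never opens the practice-level CLAUDE.md, so creating a matter cannot switch to it.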

### `list`

Enumerate `matters/*/matter.md`. Read each file's front-matter or first few lines to extract status. Print a table:

| Slug | Client | Matter type | Status | Opened | Active |
|---|---|---|---|---|---|

Mark the currently active matter with `*` in the Active column. List matters in `_archived/*` under a separate "Archived" heading if any exist.
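
A sketch of the listing, assuming each `matter.md` follows the template in this file. The helper names, the `?` placeholder for a missing field, and the `## Archived` heading level are assumptions.

```python
import re
from pathlib import Path
from typing import List, Optional

HEADER = [
    "| Slug | Client | Matter type | Status | Opened | Active |",
    "|---|---|---|---|---|---|",
]


def first_match(pattern: str, text: str) -> str:
    """Hypothetical helper: first capture group, or '?' (assumed placeholder)."""
    match = re.search(pattern, text, re.M)
    return match.group(1).strip() if match else "?"


def table_rows(folder: Path, active: Optional[str]) -> List[str]:
    """Hypothetical helper: one table row per <folder>/<slug>/matter.md."""
    rows = []
    for path in sorted(folder.glob("*/matter.md")):
        text = path.read_text(encoding="utf-8")
        slug = path.parent.name
        cells = [
            slug,
            first_match(r"^\*\*Client:\*\*[ \t]*(.+)$", text),
            # First non-blank line under the "## Matter type" heading.
            first_match(r"^## Matter type\n+(.+)$", text),
            first_match(r"^\*\*Status:\*\*[ \t]*(.+)$", text),
            first_match(r"^\*\*Opened:\*\*[ \t]*(.+)$", text),
            "*" if slug == active else "",
        ]
        rows.append("| " + " | ".join(cells) + " |")
    return rows


def list_matters(matters: Path, active: Optional[str]) -> str:
    """Hypothetical helper: main table, then an Archived table if any exist."""
    lines = HEADER + table_rows(matters, active)
    archived = table_rows(matters / "_archived", None)
    if archived:
        lines += ["", "## Archived", ""] + HEADER + archived
    return "\n".join(lines)
```

The `*/matter.md` glob matches one folder level only, so archived matters never appear in the first table.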

### `switch <slug>`

1. Confirm `matters/<slug>/matter.md` exists. If not, offer `/regulatory-legal:matter-workspace new <slug>`.
2. Edit the `Active matter:` line in the practice-level CLAUDE.md to `Active matter: <slug>`.
3. Show the user a summary of `matter.md` so they can confirm they're on the right matter.
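
These steps can be sketched as a one-line edit guarded by an existence check. The sketch assumes the user has confirmed the write. The pattern accepts the label with or without bold markers. `switch_matter` is hypothetical, and `root` stands for the plugin config folder.

```python
import re
from pathlib import Path


def switch_matter(root: Path, slug: str) -> str:
    """Hypothetical helper: set the active matter and return its matter.md text."""
    matter_file = root / "matters" / slug / "matter.md"
    if not matter_file.is_file():
        raise FileNotFoundError(
            f"no such matter; offer /regulatory-legal:matter-workspace new {slug}"
        )
    config = root / "CLAUDE.md"
    # Replace only the value on the "Active matter:" line, keeping its label.
    updated, count = re.subn(
        r"^((?:\*\*)?Active matter:(?:\*\*)?).*$",
        lambda m: f"{m.group(1)} {slug}",
        config.read_text(encoding="utf-8"),
        count=1,
        flags=re.M,
    )
    if count == 0:
        raise ValueError("no 'Active matter:' line in CLAUDE.md")
    config.write_text(updated, encoding="utf-8")
    # The caller summarizes this text for the user.
    return matter_file.read_text(encoding="utf-8")
```

An archived slug fails the existence check, so a closed matter cannot become active through `switch`.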

### `close <slug>`

1. Confirm `matters/<slug>/` exists.
2. Add a "Closed" entry with today's date to `matters/<slug>/history.md`, above the existing entries (the log is most recent at top).
3. Move `matters/<slug>/` → `matters/_archived/<slug>/`.
4. If the closed matter was the active matter, set `Active matter:` to `none — practice-level context only`.
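
A minimal sketch of the close sequence, assuming the user has confirmed the write and `history.md` follows the seed format (newest entry directly under the `---` rule). The `close_matter` name and the "Matter closed" heading text are the sketch's own; `root` stands for the plugin config folder.

```python
import re
from datetime import date
from pathlib import Path

DETACHED = "none \u2014 practice-level context only"


def close_matter(root: Path, slug: str, today: date) -> Path:
    """Hypothetical helper: log the close, archive the folder, detach if active."""
    source = root / "matters" / slug
    target = root / "matters" / "_archived" / slug
    if not source.is_dir():
        raise FileNotFoundError(f"no such matter: {slug}")
    if target.exists():
        # Stop rather than overwrite an archived matter.
        raise FileExistsError(f"already archived: {slug}")

    # Insert the entry just below the "---" rule so it sits above older entries.
    history = source / "history.md"
    head, rule, entries = history.read_text(encoding="utf-8").partition("\n---\n")
    entry = f"\n## {today.isoformat()} \u2014 Matter closed\n"  # illustrative wording
    history.write_text(head + rule + entry + entries, encoding="utf-8")

    # Move the folder; nothing is deleted.
    target.parent.mkdir(parents=True, exist_ok=True)
    source.rename(target)

    # The pattern matches only when this slug is the active matter (plain or bold label).
    config = root / "CLAUDE.md"
    updated = re.sub(
        rf"^((?:\*\*)?Active matter:(?:\*\*)?)[ \t]*{re.escape(slug)}[ \t]*$",
        lambda m: f"{m.group(1)} {DETACHED}",
        config.read_text(encoding="utf-8"),
        flags=re.M,
    )
    config.write_text(updated, encoding="utf-8")
    return target
```

The steps do not mention the `**Status:**` field in `matter.md`, so the sketch leaves it unchanged.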

### `none`

Confirm with the user, then set `Active matter:` in the practice-level CLAUDE.md to `none — practice-level context only`.
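
One way to support the confirmation is to compute the new file text and a diff without writing anything. Showing a unified diff is an illustrative choice, `preview_detach` is a hypothetical name, and the sketch accepts the label with or without bold markers.

```python
import difflib
import re
from typing import Tuple

DETACHED = "none \u2014 practice-level context only"


def preview_detach(claude_md: str) -> Tuple[str, str]:
    """Hypothetical helper: return (new text, diff to show) without writing."""
    # Match the "Active matter:" label, plain or bold, and keep it.
    updated = re.sub(
        r"^((?:\*\*)?Active matter:(?:\*\*)?).*$",
        lambda m: f"{m.group(1)} {DETACHED}",
        claude_md,
        count=1,
        flags=re.M,
    )
    # n=0 limits the diff to the changed line, with no surrounding context.
    diff = difflib.unified_diff(
        claude_md.splitlines(keepends=True),
        updated.splitlines(keepends=True),
        fromfile="CLAUDE.md",
        tofile="CLAUDE.md (proposed)",
        n=0,
    )
    return updated, "".join(diff)
```

If the line already holds the detached value, the diff is empty and there is nothing to write.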

## `matter.md` template

```markdown
[WORK-PRODUCT HEADER — per plugin config ## Outputs — differs by role; see `## Who's using this` in the practice-level CLAUDE.md]

# Matter: [Client] — [short description]

**Slug:** [slug]
**Opened:** [YYYY-MM-DD]
**Status:** active
**Confidentiality:** [standard / heightened / clean-team]

---

## Parties

**Client:** [name]
**Counterparty:** [name(s)]

## Matter type

[vendor MSA | customer agreement | NDA | SaaS subscription | amendment | renewal | other — with one-line rationale]

## Key facts

[2–5 sentences. What this matter is about. Who the stakeholders are. What's at stake. What makes it different from the default playbook.]

## Matter-specific overrides

*Any deviation from the practice-level playbook that applies to this matter and only this matter.*

- [e.g., "LoL cap: client requires 24 months, not house standard 12."]
- [e.g., "Tone: relationship-preserving — counterparty is a strategic partner."]
- [e.g., "Governing law: must be English law, not Delaware."]

## Related matters

- [slug — one line why related]

## Notes on confidentiality

[If heightened or clean-team, describe why. Who may see matter files. Whether cross-matter context is permissible even if globally on.]
```

## `history.md` seed

```markdown
# History: [Client] — [short description]

Append-only event log. Most recent at top.

---

## [YYYY-MM-DD] — Matter opened

Intake completed. Slug: `[slug]`. Status: active.
[Any initial context worth preserving beyond matter.md — e.g., "Opened in response to inbound MSA draft from [counterparty]."]
```

## Cross-matter context

The practice-level CLAUDE.md has a `Cross-matter context:` flag. When it's `off` (the default), a skill working in matter A **never reads** files in `matters/B/` for any other matter `B`, with no exceptions. This is the confidentiality guarantee the setting exists to provide.

When it's `on`, a skill may read files across matter folders only when the user explicitly asks it to (e.g., "compare our position on liability caps across the last five vendor matters"). Even when `on`, the default is to load only the active matter unless the user asks for a cross-matter view.
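
The rule reduces to a small check, sketched below. The function name and parameters are hypothetical, and treating archived matters as other matters is an assumption. The sketch does not model the per-matter limits a user may record under `## Notes on confidentiality`.

```python
from pathlib import Path
from typing import Optional


def cross_matter_rule_allows(
    matters: Path,
    target: Path,
    active: Optional[str],
    flag_on: bool,
    user_asked: bool,
) -> bool:
    """Hypothetical helper: does the cross-matter rule permit reading target?"""
    try:
        # resolve() collapses ".." and symlinks before the folders are compared.
        relative = target.resolve().relative_to(matters.resolve())
    except ValueError:
        # Files outside matters/ are not governed by this flag.
        return True
    if relative.parts[:1] == (active,):
        return True  # inside the active matter's own folder
    # Any other folder (assumption: including _archived/) needs both conditions.
    return flag_on and user_asked
```

Resolving the path first matters: a path such as `matters/A/../B/matter.md` points into matter B and is judged as a cross-matter read.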

## What this skill does not do

- **Run a conflicts check.** Conflicts are the practitioner's or firm's job; the intake captures only what the user declares.
- **Enforce retention.** Closing archives a matter; it does not delete. Retention policy is out of scope.
- **Auto-route outputs.** The substantive skill decides where to write; this skill tells it *which folder* is active, not what to put in it.
- **Decide whether cross-matter access is appropriate.** It reads the flag and obeys.
