---
name: policy-diff
description: Diff a specific regulatory change against the indexed policy library. Use when a reg has changed and you need to know which policies it touches and what the gap is, when the user says "diff this reg against our policies", "which policy does this affect", or "gap analysis", or when reg-feed-watcher hands off a material item.
argument-hint: "[reg name, or paste reg text/summary]"
---

# /policy-diff

1. Load `~/.claude/plugins/config/claude-for-legal/regulatory-legal/CLAUDE.md` → policy library index.
2. Use the workflow below.
3. Extract requirements from the reg. Match to indexed policies.
4. Output a per-requirement gap analysis that names which policies need updating.

---

## Matter context

**Matter context.** Check `## Matter workspaces` in the practice-level CLAUDE.md. If `Enabled` is `✗` (the default for in-house users), skip the rest of this paragraph — skills use practice-level context and the matter machinery is invisible. If enabled and there is no active matter, ask: "Which matter is this for? Run `/regulatory-legal:matter-workspace switch <slug>` or say `practice-level`." Load the active matter's `matter.md` for matter-specific context and overrides. Write outputs to the matter folder at `~/.claude/plugins/config/claude-for-legal/regulatory-legal/matters/<matter-slug>/`. Never read another matter's files unless `Cross-matter context` is `on`.
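
The matter rules reduce to two small checks. A minimal sketch, assuming the `Enabled` and `Cross-matter context` settings have already been read into booleans; the function names and return labels are hypothetical, and only the folder path comes from this skill.

```python
from pathlib import Path
from typing import Optional

# Matter folder root, as given in this skill ("~" is left unexpanded here).
MATTERS = Path("~/.claude/plugins/config/claude-for-legal/regulatory-legal/matters")


def resolve_context(enabled: bool, active_slug: Optional[str]) -> tuple[str, Optional[Path]]:
    """Hypothetical helper: return (mode, output folder)."""
    if not enabled:
        # Matter workspaces are off: use practice-level context only.
        return "practice-level", None
    if not active_slug:
        # Enabled but no active matter: ask the user which matter this is for.
        return "ask", None
    return "matter", MATTERS / active_slug


def may_read_matter(slug: str, active_slug: str, cross_matter_on: bool) -> bool:
    """Hypothetical helper: other matters are readable only with cross-matter context on."""
    return slug == active_slug or cross_matter_on
```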

---

## Purpose

A reg changed. You have policies. This skill finds which policies the change touches and what the gap is between "what the reg now requires" and "what the policy says."

## Load context

Read the policy library index (policies, locations, owners) from `~/.claude/plugins/config/claude-for-legal/regulatory-legal/CLAUDE.md`.

## Scope integrity

If the user asks you to exclude a policy section, requirement, or category from the diff:

1. Do it — the user owns the scope.
2. But flag it, loudly and permanently: "⚠️ SCOPE LIMITATION: Section [X] excluded at user request. This diff does not reflect the full policy. Gaps in the excluded area are NOT identified." Place this banner above the header and carry it to every downstream artifact.
3. Hand the flag to `gap-surfacer`: "This diff was scope-limited. Do not represent it as a complete compliance picture." Include the scope-limitation banner verbatim on any gap tracker entry derived from this diff.
4. Tell the user what the exclusion does to the result, e.g.: "Excluding vendor management means the diff will show 'no policy addresses vendor management', which is worse than showing the gap."

A compliance artifact built on an undisclosed scope exclusion looks like concealment in discovery. The flag is the difference between "we scoped the review" and "we hid the problem."
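
One way to keep the flag permanent is to generate the banner from a single template and apply it to every artifact. A minimal sketch, assuming artifacts are plain strings and each excluded section gets its own banner; both function names are hypothetical.

```python
def scope_banner(section: str) -> str:
    """Hypothetical helper: the scope-limitation banner with [X] filled in."""
    return (
        f"⚠️ SCOPE LIMITATION: Section {section} excluded at user request. "
        "This diff does not reflect the full policy. "
        "Gaps in the excluded area are NOT identified."
    )


def with_scope_banners(artifact: str, excluded: list[str]) -> str:
    """Hypothetical helper: prepend any banner the artifact doesn't already contain."""
    # Assumption: one banner per excluded section.
    missing = [b for b in map(scope_banner, excluded) if b not in artifact]
    return "\n\n".join(missing + [artifact])
```

Because banners already present are skipped, the same call can run on the diff and again on each gap tracker entry without stacking duplicates.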

## Workflow

### Step 0: Verify rule status before you diff

Before diffing a rule against policy, confirm the rule is actually in force. Red flags that the rule may not be in force:

- The applicability/compliance date has passed by more than 30 days but you have no confirmation it wasn't delayed
- The rule is more than 12 months old
- The rule is a politically contentious final rule (major rulemakings are frequently challenged)

When you see a red flag, check for delays, stays, injunctions, rescission proposals, vacatur, or amendments (via research MCP, web search if enabled, or the Federal Register docket). If the check confirms the rule is in force, proceed. If you cannot verify (no tools connected), emit this banner ABOVE the header, before any content:

> `⚠️ RULE STATUS UNVERIFIED — I could not confirm this rule is currently in force. Final rules are frequently stayed, enjoined, delayed, or rescinded after publication. Do not treat any compliance date below as binding until you confirm the rule's status at the Federal Register docket or with outside counsel.`

When the status is unverified, also tag every due date in the output: `[due date per published rule — status unverified]`.

Rule-status uncertainty travels downstream. When handing off a gap from an unverified rule to `gap-surfacer`, mark the item `status_verified: false` so it never gets routed to an Overdue bucket on the strength of a published date alone.
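
The red-flag test and the due-date tag can be sketched as follows. Assumptions: "12 months" is approximated as 365 days counted from publication, "politically contentious" is a judgment call passed in as a boolean, and all function and parameter names are hypothetical.

```python
from datetime import date

# The due-date tag from this step (\u2014 is the dash inside the tag).
UNVERIFIED_TAG = "[due date per published rule \u2014 status unverified]"


def red_flags(today: date, published: date, compliance: date,
              delay_ruled_out: bool, contentious_final: bool) -> list[str]:
    """Hypothetical helper: reasons the rule may not be in force."""
    flags = []
    if (today - compliance).days > 30 and not delay_ruled_out:
        flags.append("compliance date passed, delay not ruled out")
    # Assumption: 12 months is treated as 365 days since publication.
    if (today - published).days > 365:
        flags.append("rule older than 12 months")
    if contentious_final:
        flags.append("contentious final rule")
    return flags


def is_unverified(flags: list[str], confirmed_in_force: bool) -> bool:
    """Hypothetical helper: True when a flag was raised and never cleared."""
    return bool(flags) and not confirmed_in_force


def format_due_date(due: date, unverified: bool) -> str:
    """Hypothetical helper: append the tag only when status is unverified."""
    return f"{due.isoformat()} {UNVERIFIED_TAG}" if unverified else due.isoformat()
```

The sketch covers only "confirmed" and "could not confirm"; it does not model a check that finds a stay, delay, or vacatur.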

### Step 1: Extract the new requirements

**No silent supplement.** If the regulatory change text is partial or ambiguous and the fuller rule isn't available from the indexed source, stop and ask. Do NOT fill the gap from web search or model knowledge without asking. Say: "I have [what you have]. To extract requirements accurately I'd need [what's missing]. Options: (1) paste the full text, (2) point me at the primary source, (3) search the web for the rule — results will be tagged `[web search — verify]` and should be checked against the issuing authority before relying, or (4) stop here. Which would you like?" A lawyer decides whether to accept lower-confidence sources; Claude does not decide for them.

**Source attribution.** Tag every citation (the regulatory citation, any cross-references, any policy excerpts) with where it came from:

- `[<regulator or research tool>]` for items retrieved from a primary source, policy library, or MCP
- `[web search — verify]` for items pulled from web search
- `[model knowledge — verify]` for items recalled from the model's training data
- `[user provided]` for items pasted in by the user

Items tagged `verify` carry higher fabrication risk and should be checked first. Never strip or collapse the tags in the output.
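
The tagging rule and the "check `verify` first" ordering can be sketched as below. The tag strings come from this step; the origin keys (`retrieved`, `web`, `model`, `user`) and function names are hypothetical.

```python
from typing import Optional

# Hypothetical origin keys mapped to this skill's tags (\u2014 is the dash in the tag).
FIXED_TAGS = {
    "web": "[web search \u2014 verify]",
    "model": "[model knowledge \u2014 verify]",
    "user": "[user provided]",
}


def source_tag(origin: str, source_name: Optional[str] = None) -> str:
    """Hypothetical helper: return the provenance tag for one citation."""
    if origin == "retrieved":
        # Retrieved items are tagged with the regulator or research tool name.
        if not source_name:
            raise ValueError("retrieved items need a regulator or tool name")
        return f"[{source_name}]"
    return FIXED_TAGS[origin]


def review_order(citations: list[tuple[str, str]]) -> list[tuple[str, str]]:
    """Hypothetical helper: put (citation, tag) pairs tagged `verify` first."""
    # False sorts before True, and sorted() is stable within each group.
    return sorted(citations, key=lambda c: not c[1].endswith("verify]"))
```

An unknown origin raises an error instead of producing an untagged citation.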

Read the regulatory change. List each discrete new or changed requirement:

| # | Requirement | Effective | Citation |
|---|---|---|---|
| 1 | [what it requires] | [date] | [section] |

Be specific. "Enhanced disclosure requirements" is not a requirement. "Must disclose X in Y format at Z point in the flow" is.
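
If the extracted requirements are held as records, the table can be generated from them. A minimal sketch, assuming a hypothetical `Requirement` record whose `citation` already includes its source tag.

```python
from dataclasses import dataclass


@dataclass
class Requirement:
    """Hypothetical record: one discrete new or changed requirement."""
    text: str
    effective: str
    citation: str  # assumption: already carries its source tag


def escape_cell(value: str) -> str:
    # A literal pipe would otherwise split the Markdown cell.
    return value.replace("|", "\\|")


def requirements_table(reqs: list[Requirement]) -> str:
    """Hypothetical helper: render the numbered requirements table."""
    lines = ["| # | Requirement | Effective | Citation |", "|---|---|---|---|"]
    for n, r in enumerate(reqs, start=1):
        cells = [str(n), r.text, r.effective, r.citation]
        lines.append("| " + " | ".join(escape_cell(c) for c in cells) + " |")
    return "\n".join(lines)
```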

### Step 2: Map to policies

For each requirement, which indexed policy is closest?

- Direct hit: policy explicitly covers this topic
- Indirect: policy covers a related topic, and this requirement is a new sub-issue
- No match: no policy addresses this — gap is "policy doesn't exist"
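
The three outcomes can be sketched with topic labels standing in for the judgment call. Assumptions: each indexed policy has a set of topic labels (the index is only described as holding policies, locations, and owners), each requirement has one main topic plus related ones, and `match_policy` is a hypothetical name.

```python
from typing import Optional


def match_policy(topic: str, related: set[str],
                 index: dict[str, set[str]]) -> tuple[str, Optional[str]]:
    """Hypothetical helper: return (match type, closest policy name)."""
    # Assumption: index maps policy name -> topic labels.
    for name, topics in index.items():
        if topic in topics:
            return "direct", name
    # No direct hit: pick the policy sharing the most related topics.
    best = max(index, key=lambda name: len(index[name] & related), default=None)
    if best is not None and index[best] & related:
        return "indirect", best
    return "no match", None
```

Label overlap only shortlists a policy; the match still has to be confirmed by reading the policy text.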

### Step 3: Diff

For each direct or indirect hit, read the policy and compare:

```markdown
### Requirement [N]: [name]

**New rule requires:** [requirement]

**Our policy ([name], last updated [date]) says:**
> "[relevant excerpt]"

**Gap:** [None — policy already covers this | Partial — policy addresses X but not Y | Full — policy contradicts or doesn't address]

**Change needed:** [specific — "add a paragraph on X" not "update the policy"]

**Policy owner:** [from index]
```
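
The None / Partial / Full rating in the template can be read as a set difference. A minimal sketch, assuming the requirement has been broken into discrete elements by hand and the reviewer has noted which ones the policy covers; `rate_gap` and its parameters are hypothetical.

```python
def rate_gap(required: set[str], covered: set[str], contradicts: bool) -> tuple[str, set[str]]:
    """Hypothetical helper: return (gap rating, elements the policy misses)."""
    if not required:
        raise ValueError("a requirement needs at least one element")
    missing = required - covered
    if contradicts or missing == required:
        # The policy contradicts the rule or addresses none of it.
        return "Full", missing
    if missing:
        # The policy addresses X but not Y.
        return "Partial", missing
    return "None", missing
```

The `missing` set is a starting point for a specific **Change needed** line.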

### Step 4: No-match gaps

Requirements with no policy match get called out separately:

```markdown
### New policy needed

Requirement [N]: [requirement]

No existing policy covers this. Options:
- Draft new policy (suggested owner: [whoever owns the closest topic])
- Add to existing [related policy] as a new section
- Determine this doesn't need a policy (one-off compliance, not ongoing)
```

## Branches by regulatory input type

### Pre-rule branch (ANPR / RFI)

If the regulatory input is an ANPR (advance notice of proposed rulemaking) or RFI (request for information), it imposes no requirements, so do NOT run a full gap-closure diff. Instead, produce a **pre-positioning analysis**:

- Name the policies that will likely need to change once a final rule issues (not today).
- Flag whether any of the ANPR's issue areas intersect with the company's practice in a way that warrants a comment letter.
- Note the comment deadline and the team's comment-decision owner from `~/.claude/plugins/config/claude-for-legal/regulatory-legal/CLAUDE.md`.
- Do NOT produce per-requirement "no gap" rows for an ANPR — there are no requirements to diff against. Produce one paragraph naming the future exposure and the policies it would touch.

### Negative-finding branch (final rule / NPRM diffed against a policy that isn't the right target)

If every requirement in the extracted list comes out as "no gap against [the named policy]," do NOT produce the full per-requirement analysis — compress to a single short paragraph:

```markdown
## Policy Diff: [Regulation name] — [Policy name]

[REGULATION] doesn't appear to require a change to [POLICY NAME]. [POLICY NAME]
§[X] already covers [Y]. The policies this regulation actually touches are
[other-policy-1] and [other-policy-2] — rerun `/regulatory-legal:policy-diff` against those.

Review on [next cycle — e.g., "at the next annual policy review"] or if
[trigger — e.g., "the rule is finalized or amended"].
```

One paragraph, one recommendation, routing note. Don't repeat the "no gap" finding for every requirement — the summary table handles that. A negative finding against the wrong target policy is a routing problem, not a compliance analysis.

### Gap branch (final rule / NPRM with at least one gap against the target policy)

Produce the full per-requirement analysis in the `## Output` format below. The detailed diff format is for diffs that actually find gaps.
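
The choice among the three branches depends only on the input type and the gap ratings. A minimal sketch, assuming one rating string per extracted requirement; `choose_branch` and its return labels are hypothetical.

```python
PRE_RULE_TYPES = {"ANPR", "RFI"}


def choose_branch(input_type: str, gap_ratings: list[str]) -> str:
    """Hypothetical helper: pick the output branch."""
    if input_type.upper() in PRE_RULE_TYPES:
        # Nothing is imposed yet, so there is nothing to diff.
        return "pre-rule"
    if not gap_ratings:
        # Assumption: an empty list for a final rule or NPRM means extraction failed.
        raise ValueError("no requirements extracted")
    if all(rating == "None" for rating in gap_ratings):
        return "negative-finding"
    return "gap"
```

The empty-list check matters because `all()` on an empty list is true, which would otherwise report a clean negative finding for a rule nobody extracted.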

## Output

```markdown
[WORK-PRODUCT HEADER — per plugin config ## Outputs — differs by role; see `## Who's using this`]

## Policy Diff: [Regulation name]

**Regulation:** [name, link]
**Effective:** [date]
**Requirements extracted:** [N]

### Bottom line

[N gaps need action by [date] — top 3: X, Y, Z]

### Summary

| # | Requirement | Policy affected | Gap | Owner |
|---|---|---|---|---|
| 1 | [short] | [policy name or "none"] | None/Partial/Full | [name] |

### Detailed diffs

[Each requirement block from Step 3]

### New policies needed

[From Step 4, if any]

### No-gap requirements

[List — useful to know what's already covered]

---

**Verify citations before relying on them.** The regulatory citations and policy references above were AI-generated and have not been checked against a primary source. Before acting on any requirement here, confirm the rule against Westlaw, your firm's research platform, or the issuing authority's website — check accuracy, effective date, and current status. AI-generated regulatory citations are sometimes fabricated, misquoted, or stale. Source tags on each requirement (e.g., `[Federal Register]`, `[web search — verify]`) show where the citation came from; `verify` tags carry higher fabrication risk and should be checked first.
```
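
The template does not say how to pick the date or the top 3 in the bottom line. One possible reading, as a sketch: use the earliest deadline among open gaps, and rank Full before Partial, then by deadline. That ranking and the name `bottom_line` are assumptions.

```python
from datetime import date

# Assumption: Full gaps outrank Partial gaps.
SEVERITY = {"Full": 0, "Partial": 1}


def bottom_line(rows: list[tuple[str, str, date]]) -> str:
    """Hypothetical helper: rows are (requirement name, gap rating, deadline)."""
    open_gaps = [row for row in rows if row[1] in SEVERITY]
    if not open_gaps:
        raise ValueError("no gaps: use the negative-finding branch")
    # Assumption: the headline date is the earliest open deadline.
    earliest = min(due for _, _, due in open_gaps)
    ranked = sorted(open_gaps, key=lambda row: (SEVERITY[row[1]], row[2]))
    top = ", ".join(name for name, _, _ in ranked[:3])
    return f"{len(open_gaps)} gaps need action by {earliest.isoformat()} \u2014 top 3: {top}"
```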

## Config-dependent fallbacks

This skill reads the policy library index from `~/.claude/plugins/config/claude-for-legal/regulatory-legal/CLAUDE.md`. When the index is empty, still `[PLACEHOLDER]`, or missing owners:

- **Policy library empty:** flag every requirement as "no policy match" by default and append to the output: "The policy library in your configuration is empty, so every requirement is flagged as a new-policy gap. If you have policies that address these requirements, add them to the library with `/regulatory-legal:cold-start-interview --redo` or by editing `~/.claude/plugins/config/claude-for-legal/regulatory-legal/CLAUDE.md`, then re-run the diff."
- **Owner missing for a matched policy:** leave the Owner cell blank in the summary and append: "Policy owners aren't set for [list]. Assign them with `/regulatory-legal:cold-start-interview --redo` or by editing the policy library in `~/.claude/plugins/config/claude-for-legal/regulatory-legal/CLAUDE.md` so gap-surfacer can route."

Say nothing about config when the library is populated and owners are set.
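
The fallback logic can be sketched as a function that returns the note to append, or nothing. Assumptions: the index has been parsed into a mapping of policy name to owner, `[PLACEHOLDER]` counts as unset, and `config_note` is a hypothetical name. The message text is from the bullets above.

```python
from typing import Optional

CONFIG = "~/.claude/plugins/config/claude-for-legal/regulatory-legal/CLAUDE.md"
REDO = "/regulatory-legal:cold-start-interview --redo"
PLACEHOLDER = "[PLACEHOLDER]"


def config_note(library: dict[str, Optional[str]], matched: list[str]) -> Optional[str]:
    """Hypothetical helper: library maps policy name -> owner (assumption)."""
    policies = {name: owner for name, owner in library.items() if name != PLACEHOLDER}
    if not policies:
        return (
            "The policy library in your configuration is empty, so every requirement is "
            "flagged as a new-policy gap. If you have policies that address these "
            f"requirements, add them to the library with `{REDO}` or by editing "
            f"`{CONFIG}`, then re-run the diff."
        )
    # Only matched policies need an owner for routing.
    unowned = [n for n in matched if policies.get(n) in (None, "", PLACEHOLDER)]
    if unowned:
        names = ", ".join(unowned)
        return (
            f"Policy owners aren't set for {names}. Assign them with `{REDO}` or by "
            f"editing the policy library in `{CONFIG}` so gap-surfacer can route."
        )
    return None  # populated and owned: say nothing about config
```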

## Handoff

Hand every Partial or Full gap to `gap-surfacer`, where it becomes a tracked item with an owner and a deadline.
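
A sketch of the handoff payload, with the rule-status flag traveling on each item. The keys are fields from the `gap-surfacer` tracker (`gap-tracker.yaml`); `handoff_items` is a hypothetical helper.

```python
def handoff_items(rows: list[dict], status_verified: bool) -> list[dict]:
    """Hypothetical helper: one tracked item per Partial or Full gap."""
    items = []
    for row in rows:
        if row["gap"] not in ("Partial", "Full"):
            continue  # only Partial and Full gaps are handed off here
        item = {
            "requirement": row["requirement"],
            "gap_type": row["gap"].lower(),  # "partial" or "full"
            "owner": row.get("owner"),  # None when the index has no owner
            "due": row["deadline"],
            "status_verified": status_verified,
        }
        items.append(item)
    return items
```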

## Close with the next-steps decision tree

End with the next-steps decision tree per CLAUDE.md `## Outputs`. Customize the options to what this skill just produced — the five default branches (draft the X, escalate, get more facts, watch and wait, something else) are a starting point, not a lock-in. The tree is the output; the lawyer picks.

## What this skill does not do

- Draft the policy updates. It identifies what needs updating; policy-drafting (or a human) drafts.
- Interpret ambiguous regulatory text definitively. If the reg could be read two ways, say so and flag for counsel.
