---
name: policy-redraft
description: Produce a proposed marked-up policy redraft that closes a gap found by /regulatory-legal:gaps or /regulatory-legal:policy-diff. A first draft for internal review — not for direct application to approved policy documents. Use when the user says "redraft the policy", "draft the policy fix", "mark up the policy", or when gap-surfacer hands off a gap for drafting.
argument-hint: "[GAP-ID or gap description]"
---

# /policy-redraft

1. Load `~/.claude/plugins/config/claude-for-legal/regulatory-legal/CLAUDE.md` → policy library index + practice profile.
2. Use the workflow below.
3. Gather inputs: the gap (from `/regulatory-legal:gaps` output or described directly), the current approved policy text, the rule text.
4. Verify the rule is current (per the policy-diff rule-status check). If you can't verify, emit the `⚠️ RULE STATUS UNVERIFIED` banner.
5. Produce a marked-up redraft of the affected policy section(s) — smallest-possible edit, `[verify]` tags carried through, inline comments explaining WHY each change was made.
6. Output a Policy Redraft Memo. Write it to a new file named `[policy-name]-proposed-redraft-[YYYY-MM-DD].md` — never write to the source policy document.
7. Do NOT close the gap in the tracker. The gap closes when the redraft is applied AND approved, which is the policy owner's action.

---

> This skill produces a **proposal**, not an edit. It writes to a new file with a clearly-marked draft filename. It never writes over a source policy document, and it never closes a gap in the tracker — the gap closes when the redraft is applied AND approved by the policy owner.

## Matter context

Check `## Matter workspaces` in the practice-level CLAUDE.md. If `Enabled` is `✗` (the default for in-house users), skip the rest of this paragraph: skills use practice-level context and the matter machinery is invisible. If enabled and there is no active matter, ask: "Which matter is this for? Run `/regulatory-legal:matter-workspace switch <slug>` or say `practice-level`." Load the active matter's `matter.md` for matter-specific context and overrides. Write outputs to the matter folder at `~/.claude/plugins/config/claude-for-legal/regulatory-legal/matters/<matter-slug>/`. Never read another matter's files unless `Cross-matter context` is `on`.
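
The branching above can be sketched as a small decision function. This is a minimal illustration, assuming the `Enabled` and `Cross-matter context` settings have already been read into booleans; the function names and the mode strings are hypothetical, not part of the plugin.

```python
from pathlib import Path
from typing import Optional, Tuple

# Matter folder root from the paragraph above; call .expanduser() before real I/O.
MATTERS_ROOT = Path("~/.claude/plugins/config/claude-for-legal/regulatory-legal/matters")


def resolve_context(enabled: bool, active_matter: Optional[str]) -> Tuple[str, Optional[Path]]:
    """Hypothetical helper: return (mode, matter folder or None)."""
    if not enabled or active_matter == "practice-level":
        return "practice-level", None  # matter machinery stays invisible
    if active_matter is None:
        return "ask-user", None  # enabled, but no matter selected yet
    return "matter", MATTERS_ROOT / active_matter


def may_read_matter(target: str, active_matter: Optional[str], cross_matter_on: bool) -> bool:
    """Hypothetical helper: other matters are readable only when cross-matter context is on."""
    return target == active_matter or cross_matter_on
```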

---

## Purpose

Gap-surfacer finds the gap. Policy-diff names what needs to change. This skill takes the next step and produces a marked-up redraft of the affected policy section — small, specific, flagged — as a first draft for the policy owner's review.

## Hard guardrails — read these first

These are the load-bearing rules. If any of them would be violated, stop and ask.

1. **This is a PROPOSAL, not an edit.** Never write directly to a source policy document. The output goes to a new file named `[policy-name]-proposed-redraft-[YYYY-MM-DD].md` (inside the matter workspace if one is active), never to `[policy-name].md`.
2. **Never close the gap in the tracker.** Gaps close when the redraft is APPLIED AND APPROVED — that is the policy owner's action, not yours. If the user says "close the gap now that you've redrafted it," decline: "I produce the proposal. The gap closes when you've reviewed, applied, and approved the change. When that's done, tell me and I'll update the tracker."
3. **"Apply this for me" is not in scope.** If the user asks you to apply the redraft to the source policy: "I don't apply policy changes — that's the policy owner's action after review and approval. I produce the proposal. When it's been reviewed and approved, tell me and I'll update the gap tracker."
4. **Confirm the policy version before redrafting.** If the user gives you a file, ask: "Is this the approved version of the policy, and is it the latest? A redraft against an outdated policy creates divergence." If they paste text, trust but flag in the reviewer note.
5. **Smallest-possible edit.** Strike a word before a sentence, a sentence before a paragraph, a paragraph before a section. Only touch sections affected by the gap. Don't restyle the policy.
6. **Carry `[verify]` tags through.** Any effective date, threshold, citation, or requirement that came from model knowledge or an unverified source gets tagged in the redraft itself, not just in the memo.

## Step 1: Gather inputs

Three inputs are required. If any is missing, ask — don't infer.

### 1a. The gap

One of:
- A `GAP-ID` from the gap tracker — load the entry from `~/.claude/plugins/config/claude-for-legal/regulatory-legal/gap-tracker.yaml` (or the matter-level equivalent).
- A gap described in the user's message — capture the requirement, the regulation, and the affected policy.
- A diff summary pasted from `/regulatory-legal:policy-diff` output.

### 1b. The current policy text

One of:
- A file path — read it, then ask: "Is this the approved version of the policy, and is it the latest? A redraft against an outdated policy creates divergence." Note the answer in the reviewer note.
- Pasted text — trust but flag in the reviewer note: "Policy text was pasted directly; I assumed it was the current approved version. Confirm before applying."
- Neither — ask for one. Do not guess at the policy text from the gap tracker or from web search.

### 1c. The rule text

One of:
- The diff output (already has the rule extracted and tagged).
- A fetched regulation — note the source with a provenance tag.
- Pasted rule text from the user — tag `[user provided]`.

If the rule text is partial or ambiguous, apply the **no silent supplement** rule from CLAUDE.md: offer the user the options (paste full text, point at primary source, web-search-with-verify-tag, or stop), and wait.
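
One way to picture the input gate is a check that returns the questions still blocking the redraft. This is a rough sketch: the function name, the `rule_complete` flag, and the question wording are assumptions for illustration.

```python
from typing import List, Optional


def _present(text: Optional[str]) -> bool:
    """Treat None, empty, and whitespace-only input as missing."""
    return bool(text and text.strip())


def blocking_questions(
    gap: Optional[str],
    policy_text: Optional[str],
    rule_text: Optional[str],
    rule_complete: bool = True,  # assumption: a judgment call made after reading the rule
) -> List[str]:
    """Hypothetical helper: list what to ask the user. An empty list means proceed."""
    questions = []
    if not _present(gap):
        questions.append("Which gap? Give a GAP-ID, a description, or a diff summary.")
    if not _present(policy_text):
        questions.append("Paste the current policy text or point me at the file.")
    if not _present(rule_text):
        questions.append("Provide the rule text or the diff output.")
    elif not rule_complete:
        # No silent supplement: offer the options and wait instead of filling the hole.
        questions.append(
            "Rule text is partial: paste the full text, point at the primary source, "
            "allow a web search with verify tags, or stop?"
        )
    return questions
```

The function only ever asks; it has no branch that infers a missing input.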

## Step 2: Verify the rule is current

Use the same rule-status check pattern as `policy-diff`. Red flags that the rule may not be in force:

- The applicability/compliance date passed more than 30 days ago, and nothing confirms that it took effect without delay.
- The rule is more than 12 months old.
- The rule is a politically contentious final rule (major rulemakings are frequently challenged).

When you see a red flag, check (via research MCP, web search if enabled, or the Federal Register docket) for: delays, stays, injunctions, rescission proposals, vacatur, or amendments. If you can verify the rule is in force, proceed. If you cannot verify:

> `⚠️ RULE STATUS UNVERIFIED — I could not confirm this rule is currently in force. Final rules are frequently stayed, enjoined, delayed, or rescinded after publication. Do not apply this redraft until you confirm the rule's status at the Federal Register docket or with outside counsel.`

Emit that banner above the work-product header. Tag every effective/compliance date in the redraft as `[effective date per published rule — status unverified]`.
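
The red-flag screen and the banner decision can be sketched as below. This is a minimal version, where `rule_age_months`, `delay_ruled_out`, `contentious`, and `verified_in_force` are supplied from research; all names and dates are hypothetical.

```python
from datetime import date, timedelta
from typing import List


def red_flags(
    today: date,
    compliance_date: date,
    rule_age_months: float,
    delay_ruled_out: bool,
    contentious: bool,
) -> List[str]:
    """Hypothetical helper: list the reasons the rule may not be in force."""
    flags = []
    if today - compliance_date > timedelta(days=30) and not delay_ruled_out:
        flags.append("compliance date passed, delay not ruled out")
    if rule_age_months > 12:
        flags.append("rule older than 12 months")
    if contentious:
        flags.append("contentious final rule")
    return flags


def memo_top(header: str, banner: str, flags: List[str], verified_in_force: bool) -> str:
    """Hypothetical helper: put the banner above the header when a flag went unresolved."""
    if flags and not verified_in_force:
        return banner + "\n\n" + header
    return header


# Hypothetical dates: 45 days past the compliance date, rule 9 months old.
flags = red_flags(date(2025, 3, 1), date(2025, 1, 15), 9, False, False)
```

A red flag alone does not trigger the banner. It triggers the status check, and the banner appears only when that check cannot confirm the rule is in force.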

## Step 3: Produce the redraft

Produce a marked-up version of the affected policy section(s), following the rules below.

### Redline granularity — smallest possible edit

- Strike a word before a sentence.
- Strike a sentence before a paragraph.
- Strike a paragraph before a section.
- Only touch sections affected by the gap. Don't restyle the whole policy.

### Conventions

- Struck text: `~~struck text~~`
- Inserted text: `**inserted text**`
- Each change carries an inline comment explaining WHY — the rule, the cite, the gap being closed:

  > `[Change: added biometric identifiers to the PII definition per COPPA 2025 amendments, 16 CFR 312.2 (effective Apr 22 2026) [verify]]`

- Any effective date, threshold, citation, or requirement that came from model knowledge or an unverified source gets a `[verify]` tag inline — not just in the change summary.
- Carry source tags through from the diff: `[Federal Register]`, `[web search — verify]`, `[model knowledge — verify]`, `[user provided]`. Don't strip them when moving from the diff to the redraft.
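
These conventions can be sketched with a word-level diff, which also keeps the strike as small as a single word where possible. This is an illustration using Python's `difflib`, not a required tool; the function names and the sample sentence and cite are hypothetical.

```python
import difflib


def redline(current: str, proposed: str) -> str:
    """Hypothetical helper: mark removed words as ~~struck~~ and added words as **inserted**."""
    old, new = current.split(), proposed.split()  # note: collapses whitespace and newlines
    matcher = difflib.SequenceMatcher(a=old, b=new, autojunk=False)
    parts = []
    for op, i1, i2, j1, j2 in matcher.get_opcodes():
        if op == "equal":
            parts.append(" ".join(old[i1:i2]))
            continue
        if i2 > i1:  # "delete" or "replace": words leave the policy
            parts.append("~~" + " ".join(old[i1:i2]) + "~~")
        if j2 > j1:  # "insert" or "replace": words enter the policy
            parts.append("**" + " ".join(new[j1:j2]) + "**")
    return " ".join(parts)


def change_comment(what: str, cite: str, verified: bool) -> str:
    """Hypothetical helper: build the inline comment, tagging unverified cites."""
    tag = "" if verified else " [verify]"
    return f"[Change: {what} per {cite}{tag}]"


# Hypothetical provision and cite.
marked = redline("Records are kept for 30 days.", "Records are kept for 14 days.")
# marked == "Records are kept for ~~30~~ **14** days."
note = change_comment("shortened retention period", "Example Rule 1.1", verified=False)
```

`difflib` does not guarantee the minimal edit, so the markup still needs a read-through, and it works best run one paragraph at a time.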

### Scope discipline

If a section of the policy isn't affected by the gap, leave it alone. A redraft that touches sections outside the gap offers opinions nobody asked for and makes the review harder.

If you see a second gap while redrafting — a provision that's clearly out of step with the rule but wasn't in the original gap — don't silently fix it. Flag it in the reviewer note: "While redrafting for [GAP-ID], I noticed [other provision] appears to have a related issue with [requirement]. Not included in this redraft. Consider a follow-on gap."
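
A simple self-check for scope creep is to compare the redraft against the current policy section by section. This sketch assumes both versions have already been split into dicts keyed by section number; the function name and sample text are hypothetical.

```python
from typing import Dict, List, Set


def out_of_scope_changes(
    current: Dict[str, str],  # assumption: section number -> section text
    redraft: Dict[str, str],
    in_scope: Set[str],  # sections the gap actually affects
) -> List[str]:
    """Hypothetical helper: list sections edited, added, or removed outside the gap."""
    sections = current.keys() | redraft.keys()
    return sorted(
        s for s in sections
        if s not in in_scope and current.get(s) != redraft.get(s)
    )


# Hypothetical policy: the gap covers 4.3, but 5.1 was also reworded.
current = {"4.3": "Keep for 30 days.", "5.1": "Staff must train yearly."}
redraft = {"4.3": "Keep for 14 days.", "5.1": "Staff must train annually."}
creep = out_of_scope_changes(current, redraft, in_scope={"4.3"})  # ["5.1"]
```

Anything the check returns gets reverted; if the edit addressed a real second gap, it moves to the reviewer note instead.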

## Step 4: Output — Policy Redraft Memo

```markdown
[WORK-PRODUCT HEADER — per plugin config ## Outputs — differs by role; see `## Who's using this`]

> **⚠️ Reviewer note**
> - **Sources:** [Research connector: CourtListener ✓ verified | not connected — cites from training knowledge, verify before relying]
> - **Read:** [sections of the policy reviewed; what wasn't read]
> - **Flagged for your judgment:** [N items marked `[review]` inline | none]
> - **Currency:** [rule status verified against [source], [date] | unverified — see banner above]
> - **Before relying:** confirm this is the current approved version of the policy; verify rule status and effective date; get the policy owner's review; follow your policy-change approval process; update the gap tracker only when applied and approved.

## Policy Redraft: [Policy name]

**Gap:** [GAP-ID or short description]
**Regulation:** [name, citation, effective date]
**Policy:** [name, last-updated date]
**Status:** PROPOSAL — not yet reviewed or approved

### Bottom line

[One sentence: what the gap is. One sentence: what the redraft does. One sentence: what needs review.]

### Marked-up policy section(s)

[The redlined text, with inline `[Change: ...]` comments. Only the affected sections.]

### Change summary

| # | Provision | Current | Proposed | Why | Verify |
|---|---|---|---|---|---|
| 1 | §2.1 PII definition | "…names, addresses, SSNs…" | "…names, addresses, SSNs, biometric identifiers…" | COPPA 2025 amendments expand PII to cover biometrics | [Federal Register] |
| 2 | §4.3 Retention period | "30 days" | "14 days" | New rule imposes 14-day cap | `[verify — model knowledge]` |

### Before applying — checklist

- [ ] Confirm this is the current approved version of the policy being redrafted.
- [ ] Verify the rule status and effective date (Federal Register docket, or outside counsel).
- [ ] Get the policy owner's review.
- [ ] Follow your policy-change approval process.
- [ ] Update the gap tracker when applied and approved — not before.

---

**What next? Pick one and I'll help you build it out:**

1. **Apply and get sign-off** — you review, circulate to the policy owner, walk it through your approval process. When approved, tell me and I'll mark the gap closed.
2. **Get more info on [X]** — if a specific change needs more grounding (a cite verified, a threshold checked, a jurisdiction question resolved), tell me which one and I'll dig in.
3. **Escalate to [owner / GC]** — if the redraft raises something above the policy-owner's authority, I'll draft a short escalation with the facts, the proposed change, and what decision is needed.
4. **Watch and wait** — if the rule's status is uncertain or the policy owner is unavailable, I'll add a revisit note to the gap tracker.
5. **Something else** — tell me what you'd do with it.
```

## Filename

The output file name makes clear it's a draft. Use:

`[policy-name]-proposed-redraft-[YYYY-MM-DD].md`

Not `[policy-name].md`. Not `[policy-name]-v2.md`. The "proposed-redraft" label and the date are load-bearing: they keep the draft from being mistaken for the current version.

Write to the matter workspace if one is active; otherwise to the current working directory or a location the user names. Do not write to the policy library source directory.
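
The naming and location rules can be sketched as a guarded write. This is a minimal version, assuming the output directory has already been chosen and exists, and that subdirectories of the policy library are also off limits; the function and parameter names are hypothetical.

```python
from datetime import date
from pathlib import Path


def write_redraft(memo: str, policy_name: str, out_dir: Path, library_dir: Path, today: date) -> Path:
    """Hypothetical helper: write the memo to a new draft file outside the policy library."""
    out_dir, library_dir = out_dir.resolve(), library_dir.resolve()
    # Assumption: anything nested under the library counts as the library.
    if out_dir == library_dir or library_dir in out_dir.parents:
        raise ValueError("refusing to write into the policy library source directory")
    path = out_dir / f"{policy_name}-proposed-redraft-{today.isoformat()}.md"
    # Mode "x" raises FileExistsError instead of overwriting an existing file.
    with path.open("x", encoding="utf-8") as handle:
        handle.write(memo)
    return path
```

Exclusive creation means a second redraft on the same day fails loudly rather than replacing a draft someone may already be reviewing.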

## Config-dependent fallbacks

This skill reads the policy library index and owners from `~/.claude/plugins/config/claude-for-legal/regulatory-legal/CLAUDE.md`. When a value it needs is empty or still `[PLACEHOLDER]`:

- **Policy owner missing:** still produce the redraft. Note in the reviewer note: "No policy owner is set for [policy] in `## Policy library`. Assign one with `/regulatory-legal:cold-start-interview --redo` so the approval path is routable."
- **Policy library empty and the gap doesn't name a specific policy:** stop and ask: "I need the current policy text to redraft. Paste the text of the affected policy, or point me at the file."

Say nothing about config when the values are populated.
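
The fallbacks reduce to three outcomes, sketched here. This assumes the library entries and the owner have already been read out of the config as strings; the function names and outcome labels are hypothetical.

```python
from typing import List, Optional


def is_unset(value: Optional[str]) -> bool:
    """True when a config value is missing, blank, or still the placeholder."""
    return value is None or value.strip() in ("", "[PLACEHOLDER]")


def config_action(
    library_entries: List[str],  # assumption: one string per policy library row
    named_policy: Optional[str],  # policy named by the gap, if any
    owner: Optional[str],
) -> str:
    """Hypothetical helper: pick the fallback for the current config state."""
    library_empty = all(is_unset(entry) for entry in library_entries)
    if library_empty and is_unset(named_policy):
        return "stop-and-ask"  # nothing to redraft against
    if is_unset(owner):
        return "redraft-with-owner-note"  # proceed, flag it in the reviewer note
    return "redraft"  # values populated: say nothing about config
```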

## Interactions with other skills

- **Upstream inputs** come from `policy-diff` (per-requirement gap analysis) and `gap-surfacer` (the tracker). Carry their source tags and `[verify]` flags through.
- **Gap tracker state:** producing a redraft does NOT change the tracker. It doesn't mark the gap closed, doesn't mark it in-progress, and doesn't touch `notified`. The paper trail comes later: once the redraft is applied and approved, the policy owner or the user can update the gap entry with a resolution note (see `/regulatory-legal:gaps --close`).
- **Severity floor:** if the upstream gap is 🔴 or 🟠, the memo's Bottom line carries that severity. Silent demotion is a contradiction a reviewing lawyer cannot see. See CLAUDE.md `## Cross-skill severity floor`.
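
The two carry-through rules (tags and severity) lend themselves to a quick check before handing over the memo. This is a coarse sketch: it only tests whether each tag type and the severity marker appear at all, not whether they sit on the right provision. The function names are hypothetical.

```python
from typing import List

# Source tags and the verify flag used by this skill (\u2014 is the dash inside the tag).
TAGS = (
    "[Federal Register]",
    "[web search \u2014 verify]",
    "[model knowledge \u2014 verify]",
    "[user provided]",
    "[verify]",
)
RED, ORANGE = "\U0001F534", "\U0001F7E0"  # red circle, orange circle


def dropped_tags(upstream: str, redraft: str) -> List[str]:
    """Hypothetical helper: tag types present upstream but absent from the redraft."""
    return [tag for tag in TAGS if tag in upstream and tag not in redraft]


def severity_carried(upstream_severity: str, bottom_line: str) -> bool:
    """Hypothetical helper: a red or orange gap must show its marker in the Bottom line."""
    if upstream_severity not in (RED, ORANGE):
        return True  # the floor described above covers only these two levels
    return upstream_severity in bottom_line
```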

## Close with the next-steps decision tree

The decision tree is part of the Step 4 output template. Customize the options to what the redraft actually produced: if the rule status is unverified, move option 2 (get more info) up; if the policy owner isn't set, make option 3 (escalate) specific.

## What this skill does not do

- Apply the redraft to the source policy. That's the policy owner's action.
- Close the gap in the tracker. Gaps close when the redraft is applied and approved.
- Rewrite the whole policy. Smallest-possible edit to close the gap.
- Produce multi-policy redrafts. One gap, one policy, one memo. A `:package` command for multi-policy fan-out is a future skill.
- Produce the "apply" workflow. An `:apply` command with an approval gate is a future skill.
