---
name: reg-feed-watcher
description: Check regulatory feeds now and report what's new since the last check, filtered by your materiality threshold. Use when the user says "check the feeds", "what's new", "regulatory update", when running from the scheduled agent, or when manually pasting a regulatory development for classification and diff.
argument-hint: "[optional: --since DATE]"
---

# /reg-feed-watcher

1. Load `~/.claude/plugins/config/claude-for-legal/regulatory-legal/CLAUDE.md` → watchlist, materiality threshold, feed config.
2. Use the workflow below.
3. Pull each feed. Filter by materiality.
4. Output: what's new, categorized by materiality tier.

---

## Purpose

Pull the feeds. Filter by materiality. Output what's left. The filter is the
value — unfiltered feeds are noise.

## Load context

`~/.claude/plugins/config/claude-for-legal/regulatory-legal/CLAUDE.md` → watchlist, materiality threshold, feed configuration, digest output path (if set).

`references/source-catalog.md` (in this skill's directory) → curated catalog of RSS/JSON/HTML sources across US federal, US state, EU/UK, international, and secondary/aggregator categories. Use when configuring new sources or when the user's watchlist has coverage gaps (see Step 0).

## Workflow

### Step 0: Coverage check (before pulling)

Before running the pull, compare the watchlist + feed configuration in CLAUDE.md against `references/source-catalog.md`:

- Which categories (US federal / US state / EU-UK / international) does the user care about per their watchlist?
- Which of those categories have zero or very few sources configured?

If there's an obvious gap — e.g., user watches "EU regulators" in the watchlist but has only `edpb.europa.eu` configured in feeds, missing ICO, CNIL, DPC Ireland — surface it once at the top of the digest:

> **Coverage gap noticed:** Your watchlist includes [category], but only [N] feeds are configured. The source catalog lists [X] options in this category (e.g., [top 2-3 names]). Want me to suggest additions? Run `/regulatory-legal:cold-start-interview --redo` to update, or edit `~/.claude/plugins/config/claude-for-legal/regulatory-legal/CLAUDE.md` directly.

Don't raise the same gap repeatedly. If the user has explicitly said "skip state AGs for now," respect that, and record the decision in CLAUDE.md so it persists across runs.
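
The coverage check can be sketched as a comparison between the catalog and the configured feeds. This is a minimal sketch: the function name, the data shapes, the sample catalog, and the cutoff of two feeds for "very few" are all assumptions, since the skill does not fix a number.

```python
# Assumption: "zero or very few" means fewer than 2 configured feeds.
MIN_FEEDS = 2


def coverage_gaps(watched, configured, catalog, dismissed=()):
    """Hypothetical helper: return {category: (configured_count, missing_sources)}.

    Only feeds that appear in the catalog are counted as configured.
    """
    gaps = {}
    for category in watched:
        if category in dismissed:
            continue  # the user already said to skip this category
        options = catalog.get(category, [])
        have = [name for name in options if name in configured]
        missing = [name for name in options if name not in configured]
        if len(have) < MIN_FEEDS and missing:
            gaps[category] = (len(have), missing)
    return gaps


# Illustrative catalog slice, not the contents of source-catalog.md.
catalog = {
    "EU-UK": ["EDPB", "ICO", "CNIL", "DPC Ireland"],
    "US state": ["CPPA", "State AG"],
}
gaps = coverage_gaps(["EU-UK", "US state"], {"EDPB"}, catalog, dismissed={"US state"})
print(gaps)  # {'EU-UK': (1, ['ICO', 'CNIL', 'DPC Ireland'])}
```

The count fills `[N]` in the gap notice, and the first two or three missing names fill `[top 2-3 names]`.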

### Step 1: Pull

Pull from all configured feed tiers. Every installation has Tier 1. Tiers 2
and 3 are additive — use them if configured, skip if not.

**Tier 1 — Free feeds (always active)**

For each regulator in the watchlist:

- **Federal Register API** (`https://www.federalregister.gov/api/v1/documents`):
  query by agency slug, date range (since last check), and document type. Returns
  structured data: document type, title, abstract, effective date, comment
  deadline (for NPRMs), and citation. Covers all US federal agencies.
- **Direct regulator RSS:** fetch and parse any RSS URLs in the feed
  configuration in `~/.claude/plugins/config/claude-for-legal/regulatory-legal/CLAUDE.md`
  (SEC, FTC, CFPB, state agencies, EU DPAs, etc.).
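
The RSS half of this pull might look like the sketch below, assuming a plain RSS 2.0 feed that has already been downloaded (Atom feeds use different element names and are not handled). The function name, the output fields, and the sample feed are hypothetical.

```python
import xml.etree.ElementTree as ET
from datetime import datetime, timezone
from email.utils import parsedate_to_datetime


def parse_pub_date(raw):
    """Return an aware datetime, or None if the date is missing or unparseable."""
    try:
        parsed = parsedate_to_datetime(raw)
    except (TypeError, ValueError):
        return None
    # Assumption: a date with no usable offset is treated as UTC.
    return parsed if parsed.tzinfo else parsed.replace(tzinfo=timezone.utc)


def new_rss_items(xml_text, regulator, since):
    """Hypothetical helper: items published after `since`, tagged with their feed."""
    items = []
    for node in ET.fromstring(xml_text).iter("item"):
        published = parse_pub_date(node.findtext("pubDate") or "")
        if published is not None and published <= since:
            continue  # already covered by the previous check
        items.append({
            "title": (node.findtext("title") or "").strip(),
            "link": (node.findtext("link") or "").strip(),
            "tag": f"[{regulator} RSS]",
        })
    return items


# Made-up feed content for illustration only.
SAMPLE = """<rss version="2.0"><channel>
<item><title>Old item</title><link>https://example.org/a</link>
<pubDate>Mon, 06 Jan 2025 12:00:00 GMT</pubDate></item>
<item><title>New item</title><link>https://example.org/b</link>
<pubDate>Mon, 03 Feb 2025 12:00:00 GMT</pubDate></item>
</channel></rss>"""

since = datetime(2025, 1, 15, tzinfo=timezone.utc)
fresh = new_rss_items(SAMPLE, "FTC", since)
print([item["title"] for item in fresh])  # ['New item']
```

Undated items are kept rather than dropped, on the view that a repeated item costs less than a missed one.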

Agency slug reference for common watchlist regulators:

| Regulator | API slug |
|---|---|
| FTC | federal-trade-commission |
| SEC | securities-and-exchange-commission |
| CFPB | consumer-financial-protection-bureau |
| CPPA (CA) | RSS only — cppa.ca.gov/feed |
| DOL | labor-department |
| HHS | health-and-human-services-department |
| FCC | federal-communications-commission |

For any regulator not in this list: check federalregister.gov/agencies for the
correct slug, or fall back to direct RSS.
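
A minimal sketch of turning a watchlist regulator into a Federal Register query. The base URL and slugs come from this section. The `.json` suffix, the `conditions[...]` and `fields[]` parameter names, the field names, and the document type codes are assumptions to confirm against the API's own documentation; `build_query` is a hypothetical name.

```python
from datetime import date
from urllib.parse import urlencode

BASE = "https://www.federalregister.gov/api/v1/documents"

# Slugs from the table in this skill. CPPA is absent because it is RSS only.
SLUGS = {
    "FTC": "federal-trade-commission",
    "SEC": "securities-and-exchange-commission",
    "CFPB": "consumer-financial-protection-bureau",
    "DOL": "labor-department",
    "HHS": "health-and-human-services-department",
    "FCC": "federal-communications-commission",
}

# Assumed field names; verify against the API documentation.
FIELDS = ["type", "title", "abstract", "effective_on",
          "comments_close_on", "citation", "html_url"]


def build_query(regulator, since, doc_types=("RULE", "PRORULE", "NOTICE")):
    """Return a query URL, or None when the caller should fall back to RSS."""
    slug = SLUGS.get(regulator)
    if slug is None:
        return None
    # Assumed parameter names and type codes.
    params = [
        ("conditions[agencies][]", slug),
        ("conditions[publication_date][gte]", since.isoformat()),
    ]
    params += [("conditions[type][]", code) for code in doc_types]
    params += [("fields[]", field) for field in FIELDS]
    return f"{BASE}.json?{urlencode(params)}"


url = build_query("FTC", date(2025, 1, 15))
print(url)
```

The sketch only builds the URL; fetching and pagination are left out.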

**Tier 2 — Paid feeds (if configured)**

- **Paid regulatory feed MCP:** Query for updates since last check date,
  filtered to watchlist regulators.
- **CourtListener MCP:** Same query: updates since the last check date,
  filtered to watchlist regulators.

De-duplicate across tiers — the same document may appear in multiple sources.
Prefer the richest source for the enriched output.
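
One way to de-duplicate, as a sketch under two assumptions the skill does not specify: two items are the same document when regulator, item type, and normalized title match, and "richest" means the most non-empty fields. All names and sample items are hypothetical.

```python
import re


def dedupe_key(item):
    # Assumption: regulator + type + normalized title identifies a document.
    title = re.sub(r"[^a-z0-9]+", " ", item["title"].lower()).strip()
    return (item["regulator"], item["type"], title)


def richness(item):
    # Assumption: more populated fields means a richer source.
    return sum(1 for key, value in item.items() if key != "tags" and value)


def dedupe(items):
    """Keep the richest copy of each document and every source tag seen for it."""
    best, tags = {}, {}
    for item in items:
        key = dedupe_key(item)
        seen = tags.setdefault(key, [])
        for tag in item["tags"]:
            if tag not in seen:
                seen.append(tag)
        if key not in best or richness(item) > richness(best[key]):
            best[key] = item
    return [{**item, "tags": tags[key]} for key, item in best.items()]


merged = dedupe([
    {"regulator": "FTC", "type": "NPRM", "title": "Example Rule",
     "deadline": None, "tags": ["[FTC RSS]"]},
    {"regulator": "FTC", "type": "NPRM", "title": "example rule.",
     "deadline": "2025-03-01", "tags": ["[Federal Register]"]},
])
print(len(merged), merged[0]["deadline"])  # 1 2025-03-01
```

Item type is part of the key so that a proposed rule and a final rule sharing a title stay separate, and the tags are merged so that no source attribution is lost.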

**No silent supplement.** If the feed pull returns few or no results for a regulator in the watchlist, report what was found and stop. Do NOT fill the gap from web search or model knowledge without asking. Say: "The feed check returned [N] items from [regulators hit]. Coverage appears thin for [regulator / topic]. Options: (1) broaden the date window, (2) try a different feed or MCP, (3) search the web — results will be tagged `[web search — verify]` and should be checked against the issuing authority's website before relying, or (4) stop here. Which would you like?" A lawyer decides whether to accept lower-confidence sources; Claude does not decide for them.
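
Detecting thin coverage is a per-regulator count over the watchlist. A minimal sketch, assuming "few or no results" means fewer than a hypothetical `minimum` (the skill sets no number); the function name and item shape are also assumptions.

```python
from collections import Counter


def thin_coverage(watchlist, items, minimum=1):
    """Hypothetical helper: return (regulators hit, regulators with thin coverage).

    Assumption: fewer than `minimum` items counts as thin.
    """
    counts = Counter(item["regulator"] for item in items)
    hit = [name for name in watchlist if counts[name] > 0]
    thin = [name for name in watchlist if counts[name] < minimum]
    return hit, thin


pulled = [{"regulator": "FTC"}, {"regulator": "FTC"}, {"regulator": "SEC"}]
hit, thin = thin_coverage(["FTC", "SEC", "CFPB"], pulled)
print(hit, thin)  # ['FTC', 'SEC'] ['CFPB']
```

The sketch only reports. A non-empty `thin` list triggers the question to the user, never an automatic web search.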

**Source attribution.** Tag every citation and regulatory item with where it came from: `[Federal Register]`, `[<regulator> RSS]`, `[CourtListener]`, or the specific MCP tool name for items retrieved via connector; `[web search — verify]` for items from web search; `[model knowledge — verify]` for items surfaced from the model's training data; `[user provided]` for manually-pasted items. Items tagged `verify` carry higher fabrication risk than tool-retrieved items and should be checked first. Never strip or collapse the tags — they are the user's fastest signal about which citations to verify.

**Secondary sources.** Some catalog entries (IAPP, FPF, Hogan Lovells, Covington, Lexology, JD Supra, Artificial Lawyer, LawSites, and similar commentators/aggregators) report on primary regulatory action but are not the primary source. Tag any item pulled from these feeds with `[secondary source]` in addition to the feed-name tag — e.g., `[IAPP Daily Dashboard] [secondary source]`. In the digest, when a secondary-source item describes a regulator action, add a note: "→ Trace to primary: [link to regulator site if known, otherwise 'find on <regulator>.gov before relying']." Do not classify a secondary-source item as "Always material" on its own strength — bump it down a tier until the primary source is located.
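
The secondary-source rules can be sketched as below. The function and field names are hypothetical, the feed set is a partial illustration, and two readings are assumed: only "always material" items are demoted, and a known `primary_link` counts as the primary source being located.

```python
# Partial, illustrative set of commentator and aggregator feeds.
SECONDARY_FEEDS = {"IAPP Daily Dashboard", "FPF", "Lexology", "JD Supra"}


def attribute(item):
    """Hypothetical helper: return (tags, tier, trace_note) for one feed item."""
    tags = [f"[{item['feed']}]"]
    tier = item["tier"]
    if item["feed"] not in SECONDARY_FEEDS:
        return tags, tier, None

    tags.append("[secondary source]")  # added to the feed tag, never replacing it
    link = item.get("primary_link")  # assumption: set once the primary is located
    target = link or f"find on {item['regulator'].lower()}.gov before relying"
    if tier == "always material" and not link:
        tier = "review-worthy"  # one tier down until the primary is found
    return tags, tier, f"→ Trace to primary: {target}"


tags, tier, note = attribute(
    {"feed": "IAPP Daily Dashboard", "regulator": "FTC", "tier": "always material"}
)
print(" ".join(tags), tier)  # [IAPP Daily Dashboard] [secondary source] review-worthy
```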

**Tier 3 — Manual entry**

If the user has pasted regulatory text or a summary rather than invoking from
a scheduled feed check: treat the pasted content as a single item, skip to
Step 2 for classification, and record source as "manual entry." No feed pull
required. This path works regardless of subscription status.

After any feed pull, record the check timestamp. The next scheduled run pulls
from that timestamp forward.
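
A sketch of how the date window might be tracked between runs. The function names are hypothetical.

```python
from datetime import datetime, timezone


def pull_window(last_check, now):
    """Return the (start, end) of the period to pull."""
    return last_check, now


def next_last_check(window_end):
    """Timestamp to record after the pull; the next run pulls from here forward."""
    return window_end


now = datetime(2025, 2, 10, 9, 0, tzinfo=timezone.utc)
last = datetime(2025, 2, 3, 9, 0, tzinfo=timezone.utc)
start, end = pull_window(last, now)
print(start.date(), end.date())  # 2025-02-03 2025-02-10
```

Capturing `now` before the pull starts, and storing that value afterward, means an item published mid-pull falls into the next window instead of between two windows.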

### Step 2: Classify

Each item gets a materiality tier per `~/.claude/plugins/config/claude-for-legal/regulatory-legal/CLAUDE.md`:

| Item type | Default tier (check against threshold) |
|---|---|
| Final rule | Usually "always material" |
| Proposed rule / NPRM | Usually "review-worthy" — and always log comment deadline |
| ANPR (Advance Notice of Proposed Rulemaking) | Review-worthy for **strategy**, not compliance — no imposed requirements yet, but signals direction and carries a real comment deadline. Log the comment deadline. Route to `/regulatory-legal:policy-diff` only as a pre-positioning analysis, not as a gap-closure diff. |
| RFI (Request for Information) | Same as ANPR — pre-rule, no compliance obligation, but comment deadline is real and direction-signaling is the value. |
| Enforcement action | Sector match → material; related-practice match → review-worthy; neither → FYI or skip |
| Guidance | Review-worthy |
| Speech / blog / statement | FYI or skip per threshold |
| Settlement | Depends — novel theory or big number → review-worthy; routine → skip |
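
The table can be read as a default lookup that the user's threshold then overrides. This is a sketch only: the function name and flags are hypothetical, `notable` stands in for "novel theory or big number," and `low_tier` stands in for the "FYI or skip" choice the threshold makes.

```python
def default_tier(item_type, sector_match=False, practice_match=False,
                 notable=False, low_tier="FYI"):
    """Hypothetical helper: the table's default tier, before user overrides.

    Assumption: low_tier is "FYI" or "skip", taken from the user's threshold.
    """
    if item_type == "Final rule":
        return "always material"
    if item_type in {"NPRM", "ANPR", "RFI", "Guidance"}:
        return "review-worthy"
    if item_type == "Enforcement action":
        if sector_match:
            return "always material"
        return "review-worthy" if practice_match else low_tier
    if item_type == "Settlement":
        return "review-worthy" if notable else "skip"
    if item_type in {"Speech", "Blog", "Statement"}:
        return low_tier
    # Surface unknown types instead of silently dropping them.
    raise ValueError(f"unclassified item type: {item_type}")


print(default_tier("Enforcement action", practice_match=True))  # review-worthy
print(default_tier("Settlement"))  # skip
```

The flags are judgment calls made from the item's content; the lookup only applies them consistently.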

**ANPR / RFI handling — specific.** Pre-rule items are distinct from NPRMs in one important way: they don't change the law, but they do carry comment deadlines and they signal the regulator's direction. Treat them as a separate branch:

- **Do not** classify an ANPR / RFI as "always material" — the compliance impact is zero until a rule issues.
- **Do** classify as review-worthy if any of the issue areas in the notice touch the watchlist's always-material categories (e.g., an ANPR on open banking in a fintech watchlist).
- **Do** log the comment deadline to `~/.claude/plugins/config/claude-for-legal/regulatory-legal/comment-tracker.yaml` with `item_type: ANPR` or `item_type: RFI` so the downstream tracker can distinguish these from compliance gaps.
- **Do** include in the digest entry a line that says explicitly: "Pre-rule. Comment deadline [date]. Route to `/regulatory-legal:policy-diff` only as a pre-positioning analysis (no compliance gap yet)." This primes the policy-diff skill to use its compressed pre-positioning branch rather than a full gap-closure diff.
- **Route to the comment-tracker, not the gap-tracker.** Comment-decision items are not compliance gaps; they belong in the comment tracker, and `gap-surfacer` uses the `comment-decision` `gap_type` (or declines to ingest, if the team routes these separately).
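
The pre-rule branch can be sketched as follows. The function name and return shape are hypothetical, issue areas are assumed to be matched as case-insensitive labels, and the tier is left unset (`None`) for a notice that touches no always-material category.

```python
PRE_RULE = {"ANPR", "RFI"}


def handle_pre_rule(item_type, issue_areas, always_material, deadline):
    """Hypothetical helper: tier, routing, and digest line for an ANPR or RFI."""
    if item_type not in PRE_RULE:
        raise ValueError("only ANPR and RFI items take this branch")
    watched = {area.lower() for area in always_material}
    touches = any(area.lower() in watched for area in issue_areas)
    return {
        # Never "always material". Tier left unset when nothing overlaps.
        "tier": "review-worthy" if touches else None,
        "item_type": item_type,
        "route": "comment-tracker",  # not the gap-tracker
        "digest_line": (
            f"Pre-rule. Comment deadline {deadline}. Route to "
            "`/regulatory-legal:policy-diff` only as a pre-positioning "
            "analysis (no compliance gap yet)."
        ),
    }


result = handle_pre_rule("ANPR", ["Open banking"], ["open banking"], "2025-04-01")
print(result["tier"], result["route"])  # review-worthy comment-tracker
```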

**NPRM comment deadline handling:**

For every NPRM classified at any tier above "skip":

- Extract the comment deadline (the Federal Register API returns this as structured data)
- If comment tracking is enabled in `~/.claude/plugins/config/claude-for-legal/regulatory-legal/CLAUDE.md`: append to `~/.claude/plugins/config/claude-for-legal/regulatory-legal/comment-tracker.yaml`
  with status "undecided" and the default comment decision owner from that same CLAUDE.md
- Include the comment deadline in the output entry

### Step 3: Enrich

For each item above FYI tier:

- One-line summary (what changed)
- Why it might matter here (the relevance hook — "this is about [practice you do]")
- Link to source
- Effective date or comment deadline if applicable

Don't summarize FYI items individually — just count them.
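
As a sketch, enrichment splits the classified items into full entries and a count. The function name and field names are assumptions, and the summary and relevance hook are taken as already written.

```python
ABOVE_FYI = {"always material", "review-worthy"}


def enrich(items):
    """Hypothetical helper: return (entries for items above FYI, FYI count)."""
    entries, fyi_count = [], 0
    for item in items:
        if item["tier"] == "FYI":
            fyi_count += 1  # counted, not summarized
        elif item["tier"] in ABOVE_FYI:
            text = f"{item['summary']}. {item['hook']}."
            # Assumed field names; a date is shown only when one applies.
            if item.get("effective"):
                text += f" Effective {item['effective']}."
            if item.get("deadline"):
                text += f" Comment deadline {item['deadline']}."
            entries.append(f"{text}\n{item['link']}")
        # "skip" items fall through and never reach the digest.
    return entries, fyi_count


entries, fyi_count = enrich([
    {"tier": "always material", "summary": "Example change",
     "hook": "Touches an example practice", "effective": "2025-06-01",
     "link": "https://example.org/rule"},
    {"tier": "FYI"},
    {"tier": "skip"},
])
print(len(entries), fyi_count)  # 1 1
```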

## Output

The digest goes into the chat by default. **Also write it to a shareable file** whenever the output contains one or more items above FYI, unless the user's CLAUDE.md explicitly sets `Digest output → chat only`.

**File output behavior:**

1. Look for `Digest output path` in `~/.claude/plugins/config/claude-for-legal/regulatory-legal/CLAUDE.md`. If set, write there. Default if unset: `~/regulatory-legal-digests/reg-digest-YYYY-MM-DD.md`.
2. Create parent directories if needed.
3. Write the full digest as Markdown (same content as the chat output, including the work-product header, source tags, and the verify-citations footer).
4. If a file already exists at the path for today, append a new section with a timestamped subheader rather than overwriting — the same day may see multiple runs (morning digest, ad-hoc check).
5. After writing, tell the user: "Digest written to `<path>`. Share as-is, or convert to .docx with Pandoc: `pandoc <path> -o <path>.docx`."
6. If the write fails (permissions, a missing directory the user didn't authorize creating, a full disk), fall back to chat-only output and say so. Don't silently drop the file output.
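
The file output steps can be sketched as below. The default path comes from step 1; the function name, the wording of the timestamped subheader and failure message, and the treatment of the configured value as a full file path are assumptions.

```python
import tempfile
from datetime import datetime
from pathlib import Path


def write_digest(markdown, now, configured_path=None):
    """Hypothetical helper: return (path or None, message for the user)."""
    default = f"~/regulatory-legal-digests/reg-digest-{now:%Y-%m-%d}.md"
    # Assumption: a configured value is a full file path, not a directory.
    path = Path(configured_path or default).expanduser()
    try:
        path.parent.mkdir(parents=True, exist_ok=True)
        body = markdown
        if path.exists():
            # Assumed subheader wording; append so earlier runs survive.
            body = f"\n\n### Run at {now:%H:%M}\n\n{markdown}"
        with path.open("a", encoding="utf-8") as handle:
            handle.write(body)
    except OSError as exc:
        return None, f"Could not write the digest file ({exc}). Chat output only."
    return path, f"Digest written to `{path}`."


# Demo in a temporary directory: two runs on the same day.
target = Path(tempfile.mkdtemp()) / "digests" / "digest.md"
write_digest("morning digest", datetime(2025, 2, 10, 9, 0), target)
path, message = write_digest("ad-hoc check", datetime(2025, 2, 10, 15, 30), target)
print(message)
```

Catching `OSError` covers permission, path, and disk failures in one place, and the returned message keeps the failure visible to the user.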

Format on disk matches the chat format exactly (below). Markdown renders well in GitHub, Notion, Obsidian, Google Docs (via "Import as Markdown" or Pandoc), and most email clients.

```markdown
[WORK-PRODUCT HEADER — per plugin config ## Outputs — differs by role; see `## Who's using this`]

## Regulatory Feed Check — [date]

**Period:** [last check] to [now]
**Feeds checked:** [list active tiers — e.g., "Federal Register API, FTC RSS, TR"]
**Items found:** [N] total

### Bottom line

[N gaps need action by [date] — top 3: X, Y, Z]

### 🔴 Always material

**[Regulator] — [Title]**
[One-line summary]. [Relevance hook]. Effective [date].
[Link]
→ Recommend: run policy-diff against [likely affected policy]

[repeat for each]

### 🟡 Review-worthy

**[Regulator] — [Title]**
[One-line]. [Relevance]. [Deadline if any].
[Link]

[NPRMs: include "💬 Comment deadline: [date] — decision pending" if comment tracking enabled]

[repeat]

### 📝 FYI

[N] items — [expandable list of titles + links, no summaries]

---

**Last check updated to:** [timestamp]
**Comment tracker:** [N] NPRMs with open comment decisions — run /regulatory-legal:comments to review

---

**Verify citations before relying on them.** Regulatory citations here were AI-generated and have not been checked against a primary source. Before acting on any rule, guidance, or enforcement action above, confirm it against Westlaw, your firm's research platform, or the issuing authority's website — check accuracy, effective date, and current status. AI-generated regulatory citations are sometimes fabricated, misquoted, or stale. Source tags on each item (e.g., `[Federal Register]`, `[web search — verify]`) show where the citation came from; `verify` tags carry higher fabrication risk and should be checked first.
```

## Config-dependent fallbacks

This skill reads the watchlist, materiality threshold, and feed configuration from `~/.claude/plugins/config/claude-for-legal/regulatory-legal/CLAUDE.md`. When a required value is still `[PLACEHOLDER]` or empty, say so in the output — specifically, not generically:

- **Watchlist empty:** stop and say "The watchlist in your configuration is empty. I can't pull feeds without knowing which regulators to watch. Run `/regulatory-legal:cold-start-interview --redo` or edit `~/.claude/plugins/config/claude-for-legal/regulatory-legal/CLAUDE.md` and add at least one regulator."
- **Materiality threshold empty:** fall back to the default tiers and append: "This output used the default materiality tiers because your configuration doesn't have custom thresholds set. Tune them with `/regulatory-legal:cold-start-interview --redo` or by editing `~/.claude/plugins/config/claude-for-legal/regulatory-legal/CLAUDE.md`."
- **Feed configuration empty:** run Federal Register API only and append: "This output used only the free Federal Register API because your configuration doesn't list direct RSS or paid feeds. Add feeds with `/regulatory-legal:cold-start-interview --redo` or by editing `~/.claude/plugins/config/claude-for-legal/regulatory-legal/CLAUDE.md`."

Say nothing about config when the relevant values are populated.
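
The three fallbacks reduce to a short decision sketch. The config keys, the function names, and the short notice labels (which stand in for the full messages above) are hypothetical.

```python
def is_unset(value):
    """True for empty values and for text still marked [PLACEHOLDER]."""
    if isinstance(value, str):
        value = value.strip()
        return not value or value.startswith("[PLACEHOLDER")
    return not value


def plan_run(config):
    """Hypothetical helper: decide how to run and which notices to show."""
    # Assumed config keys: watchlist, threshold, feeds.
    if is_unset(config.get("watchlist")):
        return {"run": False, "notices": ["watchlist empty"]}
    plan = {"run": True, "tiers": "custom", "feeds": "configured", "notices": []}
    if is_unset(config.get("threshold")):
        plan["tiers"] = "default"
        plan["notices"].append("default tiers used")
    if is_unset(config.get("feeds")):
        plan["feeds"] = "Federal Register API only"
        plan["notices"].append("Federal Register API only")
    return plan  # an empty notices list means say nothing about config


plan = plan_run({"watchlist": ["FTC"], "threshold": "[PLACEHOLDER]", "feeds": ["FTC RSS"]})
print(plan["tiers"], plan["notices"])  # default ['default tiers used']
```

Only the empty watchlist stops the run; the other two cases continue and add a notice.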

If nothing is above FYI, say: "All quiet. [N] FYI items, nothing needing attention."

## Handoff

- **To policy-diff:** Any "always material" item with a likely policy impact → offer to run the diff.
- **To gap-surfacer:** If a diff finds a gap → tracked.
- **To comment-tracker:** Any NPRM classified above "skip" → comment deadline logged automatically if tracking is enabled.

## Close with the next-steps decision tree

End with the next-steps decision tree per CLAUDE.md `## Outputs`. Customize the options to what this skill just produced — the five default branches (draft the X, escalate, get more facts, watch and wait, something else) are a starting point, not a lock-in. The tree is the output; the lawyer picks.

## What this skill does not do

- Read every item in full. It classifies and enriches; deep reading is for the
  items that survive the filter.
- Change the materiality threshold. If the filter is wrong, edit `~/.claude/plugins/config/claude-for-legal/regulatory-legal/CLAUDE.md`.
- Require a paid regulatory feed (e.g., TR) or CourtListener. Free feeds are the baseline; paid feeds add depth.
