# Regulatory Source Catalog

A starting catalog for the reg-feed-watcher. The cold-start interview configures
which sources to watch; this catalog provides the options. URLs were verified as of
**May 2026**. Feed URLs change, so re-verify a URL if its source stops returning results.

**How to read this catalog:**
- **Format**: what the feed returns. JSON API (structured, best), RSS/Atom (semi-structured, good), HTML page (needs scraping or change detection), or Email only (requires Gmail/Outlook MCP).
- **Tier**: indicated by the section heading rather than a table column. *Primary* means the regulator itself; *Secondary* means a commentator, aggregator, or law firm summarizing primary sources. Always trace a secondary source back to the primary before treating it as authoritative.
- **Auth**: None means open; Key means a free API key that requires registration; Account means a free login; Paid means a subscription.
- **Notes**: any gotchas (rate limits, feed retirement, discovery steps).

Sources flagged ⚠️ have been reported by users or regulators as unreliable or
discontinued — verify before configuring.
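
The format ranking in the legend can be read as a routing rule: take the most
structured channel a source offers and fall back to manual entry. A minimal sketch,
assuming hypothetical names (`Source`, `Format`, `pick_channel`) that are not the
skill's actual schema, and assuming email is preferred over page watching when both
are available:

```python
from dataclasses import dataclass
from enum import Enum


class Format(Enum):
    JSON_API = "json"
    RSS_ATOM = "rss"
    HTML = "html"
    EMAIL = "email"


@dataclass(frozen=True)
class Source:
    """One catalog row. Field names are hypothetical."""
    name: str
    url: str
    formats: frozenset
    tier: str  # "primary" or "secondary"


def pick_channel(source, email_mcp=False, change_detection=False):
    """Return the most structured channel usable with the tools on hand."""
    if Format.JSON_API in source.formats:
        return "json"
    if Format.RSS_ATOM in source.formats:
        return "rss"
    # Assumption: email outranks page watching when both are possible.
    if Format.EMAIL in source.formats and email_mcp:
        return "email"
    if Format.HTML in source.formats and change_detection:
        return "page-watch"
    return "manual"


# OFAC is listed as "HTML + email" because its RSS feed was retired.
ofac = Source(
    name="OFAC Recent Actions",
    url="https://ofac.treasury.gov/recent-actions",
    formats=frozenset({Format.HTML, Format.EMAIL}),
    tier="primary",
)
print(pick_channel(ofac))                  # manual
print(pick_channel(ofac, email_mcp=True))  # email
```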

---

## US Federal — Primary

| Source | Feed URL | Format | Covers | Auth | Notes |
|---|---|---|---|---|---|
| Federal Register | `https://www.federalregister.gov/api/v1/documents.json` | JSON API | All federal rules, proposed rules, notices, presidential documents | None | Filter by `conditions[agencies][]=<slug>`, `conditions[publication_date][gte]=<YYYY-MM-DD>`, `conditions[type][]=RULE\|PRORULE\|NOTICE\|PRESDOCU`. Well-documented: federalregister.gov/developers/documentation/api/v1. Returns abstract, effective date, comment deadline, citation. **Use this first** — most federal agency documents flow through here. |
| Regulations.gov | `https://api.regulations.gov/v4/documents` | JSON API | Rulemaking dockets, public comments, supporting documents | Key (free) | Key at open.gsa.gov/api/regulationsgov/. Use for docket-level tracking and pulling comments. |
| Congress.gov | `https://api.congress.gov/v3/bill` | JSON API | Federal bills, laws, committee reports | Key (free) | Key at api.congress.gov/sign-up. Pre-built RSS also at congress.gov/rss (narrower: bills presented to President, most-viewed, floor). |
| SEC Press Releases | `https://www.sec.gov/news/pressreleases.rss` | RSS | Rules, enforcement, speeches (press releases only) | None | SEC RSS hub: sec.gov/about/rss-feeds. EDGAR structured-filing feeds are at sec.gov/structureddata/rss-feeds (updated every 10 minutes during business hours). Adopted rules typically also appear in the Federal Register, so deduplicate. |
| FTC Press Releases | `https://www.ftc.gov/feeds/press-release.xml` | RSS | Enforcement, rules, blog posts, settlements | None | Sub-feeds by topic: `ftc.gov/feeds/press-release-consumer-protection.xml`, `press-release-competition.xml`, blog feed `ftc.gov/feeds/business-blog.xml`. Feed hub: ftc.gov/news-events/stay-connected/ftc-rss-feeds. |
| CFPB Newsroom | `https://www.consumerfinance.gov/about-us/newsroom/` | HTML + RSS option on page | Rules, enforcement, circulars, blog | None | Page offers RSS subscription; the activity log at `consumerfinance.gov/activity-log/` is the broadest single URL. Major rules also in Federal Register. |
| DOJ Antitrust Division | `https://www.justice.gov/atr/news-feeds` | RSS (multiple feeds) | Press releases, speeches, statements of interest | None | Page lists several Atom/RSS URLs by content type. DOJ main press-release feed is a sibling at justice.gov (navigate from `justice.gov/news`). |
| DOJ Main | `https://www.justice.gov/news/rss` | RSS | All DOJ press releases across divisions | None | Filter client-side by topic. The Civil, Antitrust (ATR), and Civil Rights Divisions all feed in. |
| FCC Daily Digest | Subscribe via `fcc.gov/news-events/rss-feeds-and-email-updates-fcc` | RSS + email | Orders, notices, public notices | None | ECFS also offers docket-specific feeds: pick a docket from "Hot Dockets," then right-click the RSS icon to copy its URL. |
| HHS OCR | `https://www.hhs.gov/ocr/newsroom/index.html` | HTML | HIPAA enforcement, settlements, guidance | None | No direct RSS located; HHS-wide press-release feed at `hhs.gov/rss` covers OCR. Follow `@HHSOCR` on X for push alerts. |
| OFAC Recent Actions | `https://ofac.treasury.gov/recent-actions` | HTML + email | Sanctions designations, general licenses, FAQs | None | ⚠️ RSS retired January 31, 2025. Email is the supported push channel — subscribe at service.govdelivery.com/service/multi_subscribe.html?code=USTREAS. Page has a browsable list. |
| BIS (Commerce) | `https://www.bis.gov/news-updates` | HTML | Export control updates, Entity List, final rules | None | Federal Register notices index at `bis.gov/regulations/federal-register-notices` is the cleanest list. No public RSS located. |
| DOL News Releases | `https://www.dol.gov/rss/releases.xml` | RSS | Wage/hour, OSHA, OFCCP, EBSA press releases | None | Other feeds indexed at `dol.gov/rss`. |
| NIST Cybersecurity | `https://www.nist.gov/news-events/cybersecurity/rss.xml` | RSS | Cybersecurity news by topic | None | AI/blog feed: `nist.gov/blogs/cybersecurity-insights/rss.xml`. |
| CISA Alerts/Advisories | `https://www.cisa.gov/news-events/cybersecurity-advisories` | HTML + RSS option | ICS advisories, alerts | None | Verify feed URL on page; multiple sub-feeds by content type. |
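
Since the Federal Register API is the first stop, here is one way to combine its
filters into a query. A minimal sketch: the endpoint and `conditions[...]` keys come
from the table, while the `fields[]` names, the `results` and `next_page_url`
response keys, the agency slug, and the function names are assumptions to check
against the API documentation.

```python
import json
from urllib.parse import urlencode
from urllib.request import Request, urlopen

FR_ENDPOINT = "https://www.federalregister.gov/api/v1/documents.json"

# Assumed field names for abstract, effective date, comment deadline, citation.
FIELDS = ("title", "abstract", "effective_on", "comments_close_on",
          "citation", "html_url")


def federal_register_url(agencies, since, doc_types=("RULE", "PRORULE")):
    """Build a query URL; `since` is a YYYY-MM-DD string (hypothetical helper)."""
    # Keys ending in [] are repeated once per value.
    params = [("conditions[agencies][]", slug) for slug in agencies]
    params.append(("conditions[publication_date][gte]", since))
    params += [("conditions[type][]", t) for t in doc_types]
    params += [("fields[]", f) for f in FIELDS]
    return f"{FR_ENDPOINT}?{urlencode(params)}"


def fetch_documents(url):
    """Yield documents across pages. Response key names are assumptions."""
    while url:
        # Hypothetical User-Agent string; identify your own client here.
        request = Request(url, headers={"User-Agent": "reg-feed-watcher-example"})
        with urlopen(request, timeout=30) as response:
            page = json.load(response)
        yield from page.get("results", [])
        url = page.get("next_page_url")


# Assumed slug for the FTC; confirm it against the API's agency list.
query = federal_register_url(["federal-trade-commission"], "2026-05-01")
print(query)
```

Iterating over `fetch_documents(query)` performs the network calls. Setting `since`
to the date of the last run keeps each pull small.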

---

## US State — Primary

Coverage is uneven. States with active privacy or consumer-protection enforcement
are prioritized here. Many state regulators publish HTML-only pages; where there is
no RSS, configure the source as "manual" or set up web-page change detection.

| Source | Feed URL | Format | Covers | Auth | Notes |
|---|---|---|---|---|---|
| California AG | `https://oag.ca.gov/news/feed/729/oag.ca.gov` | RSS | Press releases, CCPA enforcement, multistate actions | None | Main press page: `oag.ca.gov/media/news`. |
| California Privacy Protection Agency (CPPA) | `https://cppa.ca.gov/announcements/` | HTML + email | CCPA regulations, enforcement, advisories | None | ⚠️ No direct RSS URL located; the primary channel is the email list (sign up on the page). Otherwise monitor the page for changes or use manual entry. |
| New York AG | `https://ag.ny.gov/press-releases` | HTML | Press releases, multistate AG actions | None | ⚠️ No public RSS located. Monthly archive at `ag.ny.gov/press-releases-for-month` is structured enough to scrape. |
| Texas AG — News Releases | `https://www2.texasattorneygeneral.gov/feeds/feeds.php?feed=pr` | RSS | Press releases | None | Additional feeds on `www2.texasattorneygeneral.gov/agency/feeds`. |
| Illinois AG | `https://illinoisattorneygeneral.gov/news-room/` | HTML | Press releases | None | ⚠️ No public RSS located. |
| Washington AG | `https://www.atg.wa.gov/news` | HTML + RSS option | Latest news, AG opinions, consumer alerts | None | Separate feeds for news, opinions, and consumer alerts; subscribe from the page. |
| Colorado AG | `https://coag.gov/press-releases/` | HTML | Press releases, Colorado Privacy Act (CPA) rulemaking | None | ⚠️ No public RSS located. CPA rulemaking is also published via the Colorado Secretary of State. |
| Connecticut AG | `https://portal.ct.gov/ag/press-releases/press-releases` | HTML | Press releases | None | ⚠️ No public RSS located. |
| Virginia AG | `https://www.oag.state.va.us/media-center/news-releases` | HTML | Press releases, VCDPA oversight | None | ⚠️ No public RSS located. |
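| Massachusetts AG | `https://www.mass.gov/orgs/office-of-attorney-general-maura-healey/news` (verify) | HTML | Press releases | None | ⚠️ No public RSS located. Mass.gov has per-organization newsroom pages. This URL names former AG Maura Healey, so confirm it still reaches the current office's newsroom. |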
| NYDFS | `https://www.dfs.ny.gov/reports_and_publications/press_releases` | HTML | Enforcement, regulations, cybersecurity (Part 500) | None | ⚠️ No public RSS located. |
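
For HTML-only listings that are structured enough to scrape (the New York AG monthly
archive, for example), one approach is to collect the press-release links and report
the ones not seen before. A minimal sketch: the sample HTML, the `ag.example.org`
host, the `/press-release/` path marker, and all names are hypothetical, and each real
site needs its own marker.

```python
from html.parser import HTMLParser
from urllib.parse import urljoin


class LinkCollector(HTMLParser):
    """Collect (href, link text) pairs from <a> elements."""

    def __init__(self):
        super().__init__()
        self.links = []
        self._href = None
        self._text = []

    def handle_starttag(self, tag, attrs):
        if tag == "a":
            self._href = dict(attrs).get("href")
            self._text = []

    def handle_data(self, data):
        if self._href:
            self._text.append(data)

    def handle_endtag(self, tag):
        if tag == "a" and self._href:
            text = " ".join("".join(self._text).split())  # collapse whitespace
            self.links.append((self._href, text))
            self._href = None


def new_releases(html, base_url, path_marker, seen):
    """Return {absolute URL: title} for matching links not in `seen`."""
    parser = LinkCollector()
    parser.feed(html)
    parser.close()
    found = {}
    for href, text in parser.links:
        url = urljoin(base_url, href)
        if path_marker in url and url not in seen:
            found.setdefault(url, text)  # keep the first title for repeated links
    return found


# Hypothetical listing page and previously seen URL.
SAMPLE = """
<a href="/about">About</a>
<a href="/press-release/alpha">Alpha settlement</a>
<a href="/press-release/beta">Beta
   advisory</a>
"""
seen = {"https://ag.example.org/press-release/alpha"}
fresh = new_releases(SAMPLE, "https://ag.example.org/press-releases",
                     "/press-release/", seen)
print(fresh)  # {'https://ag.example.org/press-release/beta': 'Beta advisory'}
```

This only sees links present in the served HTML; listings rendered by JavaScript
will come back empty.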

---

## EU / UK — Primary

| Source | Feed URL | Format | Covers | Auth | Notes |
|---|---|---|---|---|---|
| EDPB News | `https://www.edpb.europa.eu/news/news_en` | RSS (2 feeds offered) | Guidelines, opinions, enforcement summaries, binding decisions | None | Feeds advertised at `edpb.europa.eu/sme-data-protection-guide/faq-frequently-asked-questions/answer/how-can-i-keep-edpbs-work_en`. |
| European Commission Press Corner | `https://ec.europa.eu/commission/presscorner/` | RSS + email | Press releases, speeches, Q&As — DSA, DMA, AI Act implementing acts | None | Subscribe at `ec.europa.eu/commission/presscorner/login/en`. Narrower sub-feeds by topic. |
| EUR-Lex (OJ) | `https://eur-lex.europa.eu/` | Webservice + RSS by search | Official Journal publications | Key (free, webservice) | Use for tracking final-form regulations and directives. |
| ICO (UK) | `https://ico.org.uk/global/rss-feeds/` | RSS (multiple feeds) | Enforcement, guidance, news, consultations | None | Separate feeds for news, enforcement actions, and blog. Enforcement list also at `ico.org.uk/action-weve-taken/enforcement/`. |
| CNIL (France) | `https://www.cnil.fr/en/rss.xml` (verify) | RSS | French DPA decisions, guidance, sanctions | None | English-language news at `cnil.fr/en/news`. A third-party index (feeder.co) lists this feed URL; verify it before relying on it. |
| DPC (Ireland) | `https://www.dataprotection.ie/en/news-media/latest-news` | HTML | Inquiries, decisions, guidance — lead DPA for most US tech firms | None | ⚠️ No public RSS located. Critical source for GDPR enforcement against US companies; worth a change-detection or email subscription. |
| BfDI (Germany) | `https://www.bfdi.bund.de/EN/Home/home_node.html` | HTML | Federal German DPA | None | ⚠️ No public RSS located. |
| ENISA | — | Email | Cybersecurity, NIS2 guidance | None | ⚠️ **RSS feeds discontinued** with new website. Email alerts only until new subscription mechanism launches (`enisa.europa.eu/rss-feeds-discontinued-new-subscription-mechanism-coming-soon`). |
| FCA (UK) | `https://www.fca.org.uk/news/rss.xml` (verify) | RSS + email | UK financial services rules, enforcement, warnings | None | Email alerts at `fca.org.uk/newsletters-emails-sign-up` are the supported channel; RSS historically offered. |
| EDPS | `https://www.edps.europa.eu/press-publications/press-news_en` | HTML + RSS option | EU-institutional DPA | None | |
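
Feeds found through these pages may be RSS or Atom, which name their elements
differently. A minimal sketch that normalizes both into one item shape, assuming RSS
2.0 or Atom 1.0 input; `parse_feed`, its output keys, and the sample feed are
hypothetical.

```python
import xml.etree.ElementTree as ET

ATOM = "{http://www.w3.org/2005/Atom}"


def parse_feed(xml_data):
    """Return [{title, link, date}] from an RSS 2.0 or Atom 1.0 document."""
    root = ET.fromstring(xml_data)  # raises ET.ParseError on malformed XML
    items = []
    if root.tag == "rss":
        for item in root.iterfind("channel/item"):
            items.append({
                "title": item.findtext("title", "").strip(),
                "link": item.findtext("link", "").strip(),
                "date": item.findtext("pubDate", "").strip(),
            })
    elif root.tag == f"{ATOM}feed":
        for entry in root.iterfind(f"{ATOM}entry"):
            # Atom stores the URL in an attribute; a missing rel means "alternate".
            link = next((el.get("href", "") for el in entry.iterfind(f"{ATOM}link")
                         if el.get("rel", "alternate") == "alternate"), "")
            items.append({
                "title": entry.findtext(f"{ATOM}title", "").strip(),
                "link": link,
                "date": entry.findtext(f"{ATOM}updated", "").strip(),
            })
    else:
        raise ValueError(f"not an RSS 2.0 or Atom feed: <{root.tag}>")
    return items


# Hypothetical feed content.
SAMPLE = """<rss version="2.0"><channel><title>Example DPA</title>
<item><title>Example guidance</title><link>https://dpa.example.org/1</link>
<pubDate>Fri, 01 May 2026 09:00:00 GMT</pubDate></item>
</channel></rss>"""
items = parse_feed(SAMPLE)
print(items[0]["title"])  # Example guidance
```

Dates are left as strings because RSS and Atom use different date formats. For
untrusted feeds, a hardened XML parser such as `defusedxml` is worth considering.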

---

## International

| Source | Feed URL | Format | Covers | Auth | Notes |
|---|---|---|---|---|---|
| OECD AI Policy Observatory | `https://oecd.ai/en/` | HTML + newsletter | National AI policies, OECD guidance | None | Best for tracking non-EU, non-US AI rulemaking. |
| Council of Europe | `https://www.coe.int/en/web/portal/news` | RSS + HTML | CoE treaties including AI Framework Convention | None | |
| UK Parliament Bills | `https://bills.parliament.uk/rss/publicbills.rss` (verify) | RSS | UK bills | None | |

---

## Secondary / Aggregators

**Treat content from these sources as leads, not authority.** A secondary
source saying "the FTC issued X" means: find X on ftc.gov, then rely on it.
Tag items pulled from these feeds as `[secondary source]` in the digest.
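
The tagging rule can be sketched as below: every secondary item gets the tag, and any
link it cites to a regulator's domain is surfaced as the place to confirm the claim.
The domain list is a partial sample drawn from this catalog; the function names, line
layout, and example URLs are hypothetical.

```python
from urllib.parse import urlparse

# Partial sample of primary domains; extend to match the configured sources.
PRIMARY_DOMAINS = {"ftc.gov", "sec.gov", "federalregister.gov",
                   "edpb.europa.eu", "ico.org.uk"}


def is_primary_url(url):
    """True if the host is a primary domain or one of its subdomains."""
    host = urlparse(url).hostname or ""
    # Match on a dot boundary so "notftc.gov" does not pass as "ftc.gov".
    return any(host == d or host.endswith("." + d) for d in PRIMARY_DOMAINS)


def digest_line(title, url, tier, cited_urls=()):
    """Format one digest entry (hypothetical layout)."""
    if tier == "primary":
        return f"{title} ({url})"
    leads = [u for u in cited_urls if is_primary_url(u)]
    follow_up = f"confirm at {leads[0]}" if leads else "primary not yet located"
    return f"[secondary source] {title} ({url}); {follow_up}"


# Hypothetical law-firm alert that cites an FTC page.
line = digest_line("FTC issues X", "https://firm.example.com/alert", "secondary",
                   ["https://firm.example.com/team", "https://www.ftc.gov/x"])
print(line)
```

The tag stays on even when a primary link is found: a link to ftc.gov shows where to
look, not that the summary is accurate.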

| Source | Feed URL | Format | Covers | Auth | Notes |
|---|---|---|---|---|---|
| IAPP Daily Dashboard | `https://iapp.org/rss/daily-dashboard/` | RSS | Curated global privacy and AI governance news | None (some items paywalled) | Highest signal-to-noise ratio for privacy teams. |
| Future of Privacy Forum | `https://fpf.org/feed/` | RSS (WordPress) | Privacy commentary, state law trackers, reports | None | |
| Hogan Lovells | `https://www.hoganlovells.com/en/rss` | RSS (multiple by practice) | Client alerts, engagements | None | Offers per-practice sub-feeds. |
| Covington & Burling | `https://www.cov.com/` (verify per blog) | RSS by blog | Inside Privacy, Global Policy Watch, Inside Global Tech, Inside Tech Media | None | Each topic blog is a WordPress-style site with a standard `/feed` endpoint. |
| WilmerHale | `https://www.wilmerhale.com/` | Email / HTML | Client alerts | None | ⚠️ No consolidated public RSS located; email subscription is primary. |
| Wilson Sonsini | `https://www.wsgr.com/` | Email / HTML | Client alerts | None | ⚠️ No consolidated public RSS located. |
| Lexology | `https://www.lexology.com/account/rss` | RSS (customizable by topic/jurisdiction) | Aggregated firm alerts | Account (free) | Lets you build feeds filtered by both topic and jurisdiction. Owned by Law Business Research (LBR). |
| JD Supra | `https://www.jdsupra.com/legal-news/rss-law-feeds.aspx` | RSS (multiple by topic) | Aggregated firm alerts | None | Broader and noisier than Lexology. |
| Artificial Lawyer | `https://www.artificiallawyer.com/feed/` | RSS | Legal tech / AI regulation news | None | |
| LawSites (Bob Ambrogi) | `https://www.lawsitesblog.com/feed` | RSS | Legal tech, also covers regulation of legal AI | None | |

---

## Sources without feeds (need web monitoring or email)

Some important sources don't publish feeds or have retired their RSS.
Monitoring them requires one of the following:
- Web-page change detection (not currently built in)
- Email newsletter forwarding (requires Gmail/Outlook MCP integration)
- Manual checking via the reg-feed-watcher "manual entry" path
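
Change detection is not built in, but the idea is small: hash a page's visible text
and compare it with the hash from the previous run. A minimal sketch, not part of the
skill; all names and the sample pages are hypothetical, and fetching the page and
persisting `state` between runs are left to the caller.

```python
import hashlib
from html.parser import HTMLParser


class VisibleText(HTMLParser):
    """Collect text outside <script> and <style> elements."""

    SKIP = {"script", "style"}

    def __init__(self):
        super().__init__()
        self.parts = []
        self._skip_depth = 0

    def handle_starttag(self, tag, attrs):
        if tag in self.SKIP:
            self._skip_depth += 1

    def handle_endtag(self, tag):
        if tag in self.SKIP and self._skip_depth:
            self._skip_depth -= 1

    def handle_data(self, data):
        if not self._skip_depth:
            self.parts.append(data)


def fingerprint(html):
    """SHA-256 of the whitespace-normalized visible text."""
    parser = VisibleText()
    parser.feed(html)
    parser.close()
    text = " ".join(" ".join(parser.parts).split())
    return hashlib.sha256(text.encode("utf-8")).hexdigest()


def has_changed(url, html, state):
    """Record the new hash; True only if it differs from a stored one."""
    digest = fingerprint(html)
    previous = state.get(url)
    state[url] = digest
    return previous is not None and previous != digest


url = "https://dpa.example.org/news"  # hypothetical page
state = {}
first = has_changed(url, "<p>Item A</p><script>t=1</script>", state)   # baseline
second = has_changed(url, "<p>Item A</p><script>t=2</script>", state)  # script only
third = has_changed(url, "<p>Item B</p><p>Item A</p>", state)          # new item
print(first, second, third)  # False False True
```

Hashing visible text rather than raw HTML ignores markup and script churn, but
rotating banners or on-page timestamps will still trigger false alarms.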

| Source | URL | Notes |
|---|---|---|
| OFAC Recent Actions | `https://ofac.treasury.gov/recent-actions` | RSS retired Jan 2025; email is supported channel |
| ENISA | `https://www.enisa.europa.eu/news` | RSS discontinued; new subscription mechanism pending |
| DPC Ireland | `https://www.dataprotection.ie/en/news-media/latest-news` | No RSS; critical for GDPR enforcement |
| CPPA | `https://cppa.ca.gov/announcements/` | Email list only; no RSS located |
| Most state AGs (NY, IL, CO, CT, VA, MA) | See state table above | Press-release HTML pages; no RSS |
| NYDFS | `https://www.dfs.ny.gov/reports_and_publications/press_releases` | HTML only |
| BIS (Commerce) | `https://www.bis.gov/news-updates` | HTML only; use Federal Register API for rule-level events |
| HHS OCR standalone | `https://www.hhs.gov/ocr/newsroom/` | Included in HHS-wide RSS but no OCR-specific feed |
| BfDI (Germany) | `https://www.bfdi.bund.de/EN/` | HTML only |
| WilmerHale, Wilson Sonsini | Firm sites | Email subscription is the primary channel |

---

## Suggested starter packs

**Privacy-focused in-house team (US + EU):**
Federal Register (FTC, HHS/OCR agency filters), FTC RSS, CFPB, CA AG, CPPA (email),
NY AG (page watch), EDPB, ICO, CNIL, DPC Ireland (page watch), IAPP, FPF.

**Commercial / regulatory in-house team (broad):**
Federal Register (all agencies of interest), SEC RSS, CFPB, DOJ Antitrust, DOJ
Main, FCC, DOL, BIS page watch, OFAC email, European Commission Press Corner,
FCA. Add IAPP + Lexology for aggregator coverage.

**AI governance team:**
Federal Register (filter: FTC, HHS, NIST, Commerce), NIST Cybersecurity RSS, EU
Commission Press Corner, EDPB, OECD AI Observatory, Council of Europe, IAPP, FPF,
Artificial Lawyer, CA AG (ADMT), CPPA.

---

## Adding a source

To add a source that isn't in this catalog:
1. Find a feed URL (try `/rss`, `/feed`, `/news.rss`, or view page source for `<link rel="alternate" type="application/rss+xml">`).
2. Confirm in a browser or with `curl` that the URL returns XML or JSON rather than an HTML page.
3. Add to the user's regulatory-legal CLAUDE.md under **Feed configuration → Direct regulator feeds**, with: source name, URL, format, what it covers.
4. If no feed exists, add it under **Sources without feeds** and decide: manual, email, or change detection.
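
Steps 1 and 2 can be sketched as follows: list the feeds a page advertises plus the
common path guesses, then check what each candidate actually returns. A minimal
sketch; the function names and sample page are hypothetical, checking for Atom
`<link>` tags is an addition to the steps, and only RSS 2.0, Atom, and JSON are
recognized.

```python
import json
import xml.etree.ElementTree as ET
from html.parser import HTMLParser
from urllib.parse import urljoin
from urllib.request import Request, urlopen

FEED_TYPES = {"application/rss+xml", "application/atom+xml"}
GUESSES = ("/rss", "/feed", "/news.rss")  # common paths from step 1


class FeedLinkFinder(HTMLParser):
    """Collect hrefs from <link rel="alternate"> tags with a feed MIME type."""

    def __init__(self):
        super().__init__()
        self.hrefs = []

    def handle_starttag(self, tag, attrs):
        a = dict(attrs)
        rels = (a.get("rel") or "").lower().split()
        mime = (a.get("type") or "").lower()
        if tag == "link" and "alternate" in rels and mime in FEED_TYPES and a.get("href"):
            self.hrefs.append(a["href"])


def candidate_urls(page_url, html):
    """Advertised feeds first, then guesses at the site root, without duplicates."""
    finder = FeedLinkFinder()
    finder.feed(html)
    finder.close()
    urls = [urljoin(page_url, h) for h in [*finder.hrefs, *GUESSES]]
    return list(dict.fromkeys(urls))


def classify(body):
    """Return "json", "rss", "atom", or None for a response body in bytes."""
    try:
        json.loads(body)
        return "json"
    except ValueError:
        pass
    try:
        tag = ET.fromstring(body).tag
    except ET.ParseError:
        return None
    return {"rss": "rss", "{http://www.w3.org/2005/Atom}feed": "atom"}.get(tag)


def check_url(url):
    """Fetch a candidate and classify it; HTTP errors propagate to the caller."""
    # Hypothetical User-Agent string.
    request = Request(url, headers={"User-Agent": "reg-feed-watcher-example"})
    with urlopen(request, timeout=30) as response:
        return classify(response.read())


# Hypothetical page that advertises one feed.
PAGE = '<link rel="alternate" type="application/rss+xml" href="/news/rss.xml">'
candidates = candidate_urls("https://agency.example.org/news/", PAGE)
print(candidates[0])  # https://agency.example.org/news/rss.xml
```

Classifying the body rather than trusting the status code catches retired feed URLs
that now serve an ordinary HTML page. If no candidate passes, go to step 4.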
